# Admins
Source: https://claude.com/docs/government/tenant-admin/admins

Tenant administrator access: what it grants, who can be added, how to add or remove an administrator, and the safeguards on the list.

> **Who this is for:** Tenant administrators who manage who else has tenant-level administrative access.

## How tenant admin access works

**Tenant administrator** access comes from a dedicated membership list, separate from any role someone holds inside an organization. Being on this list grants access to every page in the tenant admin portal: creating organizations, configuring sign-in and provisioning, writing routing rules, distributing seats, setting spend caps, and managing tenant-wide configuration. It also lets the person open any organization's admin view and act on that organization's behalf.

Adding someone here doesn't make them an owner of any organization, and making someone an organization owner doesn't put them on this list. A tenant administrator doesn't have to belong to any organization or hold a seat. An administrator in no organization shows as **No organization** here and can't use Claude until they [join one](/docs/government/tenant-admin/identity-and-access#accounts-in-no-organization).
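
One way to picture this separation is as two independent records. The following is a minimal sketch for illustration only: the `Tenant` class, its fields and methods, the `"owner"` role string, and the example addresses are all hypothetical and are not part of any Claude API.

```python
from dataclasses import dataclass, field


@dataclass
class Tenant:
    """Hypothetical model: the admin list and organization roles are kept apart."""

    # Email addresses on the tenant administrator list.
    admins: set[str] = field(default_factory=set)
    # Assumed shape: organization name -> {email: role}.
    org_roles: dict[str, dict[str, str]] = field(default_factory=dict)

    def can_open_tenant_portal(self, email: str) -> bool:
        # Only the admin list matters; organization roles are not consulted.
        return email in self.admins

    def in_any_organization(self, email: str) -> bool:
        # Only organization membership matters; the admin list is not consulted.
        return any(email in members for members in self.org_roles.values())


# Hypothetical data: one administrator with no organization, one owner who is not an administrator.
tenant = Tenant(
    admins={"ana@agency.example"},
    org_roles={"Research": {"ben@agency.example": "owner"}},
)
```

In this example, Ana can open the tenant admin portal but belongs to no organization, while Ben owns an organization but has no tenant admin access.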

Tenant administrators get an email whenever one of them adds or removes an administrator. They also get one when [directory sync](/docs/government/tenant-admin/identity-and-access#scim-provisioning) changes the email address of a tenant administrator or Primary Owner, or turns a tenant administrator's account off or on.
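
These triggers can be sketched as a small predicate, which makes it easier to see whose changes cause an email. The event names and the function are hypothetical, and the sketch covers only the triggers listed above.

```python
from enum import Enum, auto


class Event(Enum):
    """Hypothetical names for the events described on this page."""

    ADMIN_ADDED = auto()
    ADMIN_REMOVED = auto()
    SYNC_ADDRESS_CHANGED = auto()
    SYNC_ACCOUNT_TOGGLED = auto()  # Account turned off or on by directory sync.


def notifies_tenant_admins(
    event: Event, is_tenant_admin: bool, is_primary_owner: bool
) -> bool:
    """Return True if the event matches an email trigger listed above (hypothetical helper).

    The two flags describe the person the event happened to.
    """
    if event in (Event.ADMIN_ADDED, Event.ADMIN_REMOVED):
        return True
    if event is Event.SYNC_ADDRESS_CHANGED:
        return is_tenant_admin or is_primary_owner
    # The listed trigger is a tenant administrator's account being turned off or on.
    return is_tenant_admin
```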

## Adding a tenant administrator

In the **Add admin** section, start typing a name or email address and select the person from the results, then click **Grant admin** and confirm. The change takes effect immediately; the next time that person loads the portal, the tenant admin view is available to them. Adding tenant administrators is self-service and does not require any action from Anthropic.

The search covers everyone in your tenant with an active account, whatever their role.

Until [single sign-on](/docs/government/tenant-admin/identity-and-access#single-sign-on) is connected, you can also add someone who has no account yet. Under **Not in the search? Add by email address**, enter their address, which must be at a [verified domain](/docs/government/tenant-admin/identity-and-access#domains), and click **Add tenant admin**. Then ask them to request an [emailed sign-in link](/docs/government/tenant-admin/identity-and-access#emailed-sign-in-link).
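
The choice between the two ways of adding someone can be sketched as a short decision function. The function, its parameters, and the status strings are hypothetical. The sketch returns `None` for any case this page doesn't cover.

```python
from typing import Optional


def add_admin_path(
    account_status: str,  # Example values: "active", "inactive", or "none".
    sso_connected: bool,
    at_verified_domain: bool,  # The address is at a verified domain.
) -> Optional[str]:
    """Return how this person can be added, or None (hypothetical helper)."""
    if account_status == "active":
        # Anyone in the tenant with an active account appears in the search.
        return "search"

    if account_status == "none" and not sso_connected and at_verified_domain:
        # No account yet: add by email address, then they request a sign-in link.
        return "email"

    return None
```

For example, a new hire at a verified domain with no account gets `"email"` before single sign-on is connected and `None` afterward.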

## Removing a tenant administrator

Click **Remove** next to a name to revoke that person's tenant admin access. The change takes effect immediately. The person keeps their account and whatever organization role they have, but loses access to this portal. Unless they are an organization's [Primary Owner](/docs/government/org-admin/users#understanding-roles), they also lose the ability to use an [emailed sign-in link](/docs/government/tenant-admin/identity-and-access#emailed-sign-in-link).

These safeguards and caveats apply when you remove someone:

* You can't remove the last remaining tenant administrator. This protects your tenant from losing all administrative access.
* Once single sign-on is connected, you can't remove the last tenant administrator whose address is at a verified domain.
* You can't remove yourself from the list. If your own access needs to be removed, ask another tenant administrator to do it.
* When an administrator leaves, remove them here. Deactivating them in your directory doesn't take them off this list.
* Any [admin API key](/docs/government/org-admin/admin-api-keys#rotate-or-revoke-a-key) that a removed administrator created or was given keeps working until you revoke it.
* If the only person on this list leaves your agency or loses account access, contact Anthropic to have a new tenant administrator appointed.
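
The three rules that block a removal can be sketched as a single check. The function, its parameters, the messages, and the order of the checks are hypothetical rather than a description of how the portal is built.

```python
from typing import Optional


def removal_blocker(
    actor: str,
    target: str,
    admins: set[str],
    sso_connected: bool,
    verified_admins: set[str],  # Administrators whose address is at a verified domain.
) -> Optional[str]:
    """Return why `actor` can't remove `target`, or None if allowed (hypothetical helper)."""
    remaining = admins - {target}

    if not remaining:
        return "last administrator"
    if actor == target:
        return "cannot remove yourself"
    # With single sign-on connected, the last verified-domain administrator must stay.
    if sso_connected and target in verified_admins and not (remaining & verified_admins):
        return "last administrator at a verified domain"
    return None
```

Passing this check only means the removal is allowed. Revoking the person's admin API keys remains a separate step.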

## Emails from Anthropic

Anthropic emails administrators about service incidents and product updates. These emails show **Claude for Government** as the sender and come from the same address as [emailed sign-in links](/docs/government/tenant-admin/identity-and-access#emailed-sign-in-link).