# Analytics at the tenant level
Source: https://claude.com/docs/government/tenant-admin/analytics

See usage and estimated spend across your tenant by organization, member, product, or model, and download the figures as CSV files.

> **Who this is for:** Tenant administrators who report on usage and estimated spend across the organizations in their tenant. If you manage a single organization, see the [Analytics](/docs/government/org-admin/analytics) page in the organization admin portal instead.

The **Analytics** page in the tenant admin portal is in beta.

## Load usage across organizations

1. In the [tenant admin portal](/docs/government/tenant-admin/overview), go to **Analytics**. If you don't see the tab, contact your Anthropic representative. The page loads the last 30 days.
2. To change the days, set **First day** and **Last day**. Days are in UTC. The range must fall within the last 365 days, counting today, and can't start before July 1, 2026.
3. To leave an organization out of the figures and the CSV files, clear its checkbox in the **Organizations** list.
4. Under **Group by**, select **Organization**, **Product**, or **Model**. For a range of up to 31 days, you can also group by **Member**, combine groupings, and set **Each row covers** to **Per day**.
5. Click **Apply**.
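
If you plan reports ahead of time, you can check a range against these limits before you load it. The following is a minimal sketch, not the portal's own validation. The `check_range` helper and its result keys are hypothetical, and it assumes that a range's length counts both **First day** and **Last day**.

```python
from datetime import date, timedelta

EARLIEST_DAY = date(2026, 7, 1)  # A range can't start before this day.
LOOKBACK_DAYS = 365              # The window counts today as one of its days.
DETAILED_MAX_DAYS = 31           # Limit for Member, combined groupings, and Per day.


def check_range(first_day: date, last_day: date, today_utc: date) -> dict:
    """Hypothetical helper: check a UTC date range against the page's limits."""
    # Today is day 1 of the window, so the oldest day is 364 days back.
    window_start = today_utc - timedelta(days=LOOKBACK_DAYS - 1)
    oldest_allowed = max(EARLIEST_DAY, window_start)
    valid = oldest_allowed <= first_day <= last_day <= today_utc
    # Assumption: the length includes both the first and the last day.
    days = (last_day - first_day).days + 1
    return {
        "valid": valid,
        "days": days,
        "detailed_options": valid and days <= DETAILED_MAX_DAYS,
    }


print(check_range(date(2026, 8, 1), date(2026, 8, 31), today_utc=date(2026, 9, 15)))
# {'valid': True, 'days': 31, 'detailed_options': True}
```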

## What tenant-level analytics figures cover

* **Estimated spend**: usage on [self-managed tiers](/docs/government/org-admin/seat-tiers#anthropic-managed-versus-self-managed-tiers), before any discount in your agreement. It's an [estimate](/docs/government/org-admin/analytics-api#what-the-estimated-cost-covers), not your invoice.
* **Requests and tokens**: usage on both Anthropic-managed and self-managed tiers.
* **Active users**: users whom Claude answered at least once in the range.
* **Members with usage**: users with any usage in the range. Opening Claude Desktop counts as usage.
* **Deactivated organizations**: listed with the others, and their usage counts in the totals.
* **Billing accounts**: the [billing account](/docs/government/overview#billing-accounts) that each organization uses today.
* **Time**: the figures include today's usage and run one to two hours behind. Figures for a range can still rise after you load them, so keep the files that you report from.
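
These definitions cover different sets of usage, which a small example can make concrete. This is a sketch with made-up records, not how the portal computes its figures. The `Usage` record, its fields, the tier labels, and all of the values are assumptions for illustration.

```python
from dataclasses import dataclass
from decimal import Decimal


@dataclass
class Usage:
    """Hypothetical record of one user's usage in the range."""
    user: str
    tier: str          # Hypothetical labels: "self_managed" or "anthropic_managed".
    requests: int
    answered: bool     # Whether Claude answered the user at least once.
    cost_usd: Decimal  # Made-up cost before discounts.


records = [
    Usage("user-a", "self_managed", 10, True, Decimal("1.50")),
    Usage("user-b", "anthropic_managed", 4, True, Decimal("0.60")),
    Usage("user-c", "self_managed", 0, False, Decimal("0")),  # Only opened Claude Desktop.
]

# Requests include both kinds of tier.
requests = sum(r.requests for r in records)
# Estimated spend includes self-managed tiers only.
spend = sum((r.cost_usd for r in records if r.tier == "self_managed"), Decimal("0"))
# Active users need at least one answer; members with usage need any usage.
active_users = {r.user for r in records if r.answered}
members_with_usage = {r.user for r in records}

print(requests, spend, len(active_users), len(members_with_usage))  # 14 1.50 2 3
```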

For the same UTC days, an organization's requests, tokens, and any estimated spend match its [Analytics API](/docs/government/org-admin/analytics-api) totals. The [Analytics](/docs/government/org-admin/analytics) page in the organization admin portal can show different figures, for the reasons in [When totals differ from the Analytics page](/docs/government/org-admin/analytics-api#when-totals-differ-from-the-analytics-page).

## Download tenant analytics as CSV files

[Load the days and organizations](#load-usage-across-organizations) that the files should cover, then click **Download CSV** and choose a file:

* **This table**, for ranges of up to 31 days: the table that you loaded, up to 50,000 rows. If the table has one row per organization, the menu leaves this file out, and the **By organization** file has those rows instead.
* **Totals**: one line for all of the selected organizations together.
* **By billing account**: a line for each [billing account](/docs/government/overview#billing-accounts) with a selected organization. The file is in the menu if your tenant's organizations use more than one billing account.
* **By organization**: a line for each selected organization, even one with no usage.
* **By organization, product, and model**: a line for each organization, product, and model with usage.
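
The conditions in this list determine which files you can expect to download. The following sketch restates them as code. The `expected_files` helper and its parameters are hypothetical.

```python
def expected_files(range_days: int, one_row_per_org: bool, billing_accounts: int) -> list:
    """Hypothetical helper: list the files that you can download.

    billing_accounts is the number of billing accounts that the tenant's
    organizations use.
    """
    files = []
    # This table is for ranges of up to 31 days.
    if range_days <= 31 and not one_row_per_org:
        files.append("This table")
    files.append("Totals")
    if billing_accounts > 1:
        files.append("By billing account")
    files.append("By organization")
    files.append("By organization, product, and model")
    return files


print(expected_files(range_days=30, one_row_per_org=True, billing_accounts=1))
# ['Totals', 'By organization', 'By organization, product, and model']
```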

In the **By organization** and **By billing account** files, a user who moved between organizations can be counted in more than one line, so the columns that begin with `active_users` can't be added up. For a count without repeats, use `active_users_counted_once` in the **Totals** file.
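
A minimal sketch of why the sum overcounts, using made-up organizations and user IDs. The sets stand in for the users behind each line's count and aren't part of the files.

```python
# Hypothetical data: user-b moved from org-1 to org-2 during the range.
active_by_org = {
    "org-1": {"user-a", "user-b"},
    "org-2": {"user-b", "user-c"},
}

# Adding the per-line counts includes user-b twice.
summed = sum(len(users) for users in active_by_org.values())

# The union counts each user once, as a count without repeats should.
counted_once = len(set().union(*active_by_org.values()))

print(summed, counted_once)  # 4 3
```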

`period_end_utc` is midnight UTC after the last day that the line covers, or the hour that the figures run up to if that's earlier. In the **This table** file, it's always midnight UTC.
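
This rule amounts to taking the earlier of two times. The following sketch shows one reading of it. The `period_end` function and its `data_through` parameter are hypothetical, it assumes that **This table** uses the midnight after the last day, and the printed timestamp format may differ from the format in the files.

```python
from datetime import date, datetime, time, timedelta, timezone


def period_end(last_day: date, data_through: datetime, this_table: bool = False) -> datetime:
    """Hypothetical helper: the expected period_end_utc value for one line.

    data_through is the UTC hour that the figures run up to.
    """
    midnight_after = datetime.combine(
        last_day + timedelta(days=1), time.min, tzinfo=timezone.utc
    )
    if this_table:
        # Assumption: This table uses the midnight after the last day.
        return midnight_after
    return min(midnight_after, data_through)


# A range that ends today stops at the hour that the figures run up to.
through = datetime(2026, 9, 15, 10, tzinfo=timezone.utc)
print(period_end(date(2026, 9, 15), through).isoformat())  # 2026-09-15T10:00:00+00:00
print(period_end(date(2026, 9, 10), through).isoformat())  # 2026-09-11T00:00:00+00:00
```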

Every file except **This table** has a `spend_covers` column, which says which requests `estimated_spend_usd_before_discounts` covers:

* `all_requests`: all of the line's requests.
* `self_managed_only`: the requests on self-managed tiers, not those counted in `anthropic_managed_tier_requests`.
* `none_all_anthropic_managed`: none. All of the line's requests ran on Anthropic-managed tiers, and `estimated_spend_usd_before_discounts` is empty.
* `no_usage`: the line has no requests.

In the **This table** file, `estimated_spend_usd` holds the same estimate and shows 0 for usage on Anthropic-managed tiers.
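
A script that adds up spend can check `spend_covers` first, so that it skips empty amounts and notes lines with requests that the estimate leaves out. This is a minimal sketch. The sample rows and the `summarize_spend` helper are made up, and the sample has only the two columns that the helper reads.

```python
import csv
import io
from decimal import Decimal

# Made-up sample with only the two columns that the helper reads.
SAMPLE = """spend_covers,estimated_spend_usd_before_discounts
all_requests,12.50
self_managed_only,4.25
none_all_anthropic_managed,
"""


def summarize_spend(rows):
    """Hypothetical helper: total the estimate and list partly covered lines."""
    total = Decimal("0")
    not_fully_covered = []
    for row_number, row in enumerate(rows, start=1):
        covers = row["spend_covers"]
        # Only these two values describe lines with estimated spend to add.
        if covers in ("all_requests", "self_managed_only"):
            total += Decimal(row["estimated_spend_usd_before_discounts"])
        # These lines have requests that the estimate doesn't cover.
        if covers in ("self_managed_only", "none_all_anthropic_managed"):
            not_fully_covered.append(row_number)
    return total, not_fully_covered


total, partial = summarize_spend(csv.DictReader(io.StringIO(SAMPLE)))
print(total, partial)  # 16.75 [2, 3]
```

`Decimal` avoids the rounding errors that binary floating-point numbers can add to dollar amounts.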

If a script reads the files, set it to expect UTF-8 with a byte order mark.
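
In Python, for example, the `utf-8-sig` encoding removes the byte order mark. With plain `utf-8`, the mark stays attached to the first column name, and lookups by that name fail. This sketch writes a made-up sample file; the file name, column order, values, and `read_export` helper are assumptions.

```python
import csv
import tempfile
from pathlib import Path


def read_export(path: Path) -> list:
    """Hypothetical helper: read a downloaded CSV file into a list of dicts."""
    # utf-8-sig skips a leading byte order mark; newline="" lets csv handle line endings.
    with open(path, encoding="utf-8-sig", newline="") as f:
        return list(csv.DictReader(f))


with tempfile.TemporaryDirectory() as tmp:
    sample = Path(tmp) / "totals.csv"  # Hypothetical file name.
    # The first three bytes are the UTF-8 byte order mark. The rest is made up.
    sample.write_bytes(
        b"\xef\xbb\xbfactive_users_counted_once,spend_covers\r\n3,all_requests\r\n"
    )
    rows = read_export(sample)

print(rows[0]["active_users_counted_once"])  # 3
```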