# Config at the tenant level
Source: https://claude.com/docs/government/tenant-admin/configuration

Set tenant-wide defaults for product behavior, lock settings so organizations can't change them, and preview how a change would affect each organization.

> **Who this is for:** Tenant administrators who set and enforce product settings across every organization in their tenant.

In the tenant view of the admin portal, go to **Settings > Config** to set tenant-wide defaults for product behavior, [lock](/docs/government/config/overview#locks) settings so organizations can't change them, and [preview](/docs/government/config/overview#previewing-impact) how a change would affect each organization.
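
As a rough mental model of how defaults, locks, and previews interact, the following is a minimal sketch in Python. It models a simple value setting, where an organization's own value replaces the tenant default unless the setting is locked. The sketch's `preview` helper compares each organization's effective value before and after a change. It covers only the tenant and organization levels and is not the product's actual resolution logic. All names (`TenantSetting`, `effective_value`, `preview`, the organization names, and the `"on"`/`"off"` values) are hypothetical.

```python
from dataclasses import dataclass, replace
from typing import Dict, Optional, Tuple


@dataclass(frozen=True)
class TenantSetting:
    """Hypothetical model of one tenant-level simple value setting."""
    value: str
    locked: bool = False


def effective_value(tenant: TenantSetting, org_value: Optional[str]) -> str:
    """Return the value an organization ends up with.

    A lock forces the tenant value; otherwise the
    organization's own value, if it has one, takes precedence.
    """
    if tenant.locked or org_value is None:
        return tenant.value
    return org_value


def preview(
    before: TenantSetting,
    after: TenantSetting,
    org_values: Dict[str, Optional[str]],
) -> Dict[str, Tuple[str, str]]:
    """Map each affected organization to its (old, new) effective value."""
    changes = {}
    for org, org_value in org_values.items():
        old = effective_value(before, org_value)
        new = effective_value(after, org_value)
        if old != new:
            changes[org] = (old, new)
    return changes


# Hypothetical data: None means the organization has not set its own value.
current = TenantSetting("off")
org_values = {"org-a": None, "org-b": "on", "org-c": "off"}

# Changing the unlocked default affects only the organization that inherits it.
print(preview(current, replace(current, value="on"), org_values))
# {'org-a': ('off', 'on')}

# Locking the default affects only the organization whose value differs from it.
print(preview(current, replace(current, locked=True), org_values))
# {'org-b': ('on', 'off')}
```

In this sketch, changing a default and locking it affect different organizations, which is why previewing a change before applying it is useful.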

The Config page lists the same settings and works the same way at the tenant and organization levels. See [How Config works](/docs/government/config/overview) for how levels, locks, and groups combine, and [Available settings](/docs/government/config/settings) for what each setting does.

To open an organization's Config page and act on that organization's behalf, select **Switch to org view**, choose the organization, and go to **Settings > Config**.