# Billing
Source: https://claude.com/docs/government/tenant-admin/credits

See each billing account's credit balance, set per-organization spend caps, and learn what a cap counts, what it stops, and when a change takes effect.

> **Who this is for:** Tenant administrators who monitor billing-account balances and set spend caps on organizations.

The **Billing** page shows each billing account's **available balance** and any credit that [expired unspent](/docs/government/org-admin/billing#billing-account) since credit was last added. This is also where you set per-organization spend caps, which limit how much any one organization can draw from its account.

> [!NOTE]
>
> The **Billing** tab appears in the navigation only when credits apply to your tenant.

## How billing works

A **billing account** is a funding pool that Anthropic sets up for your tenant. It holds a dollar balance of credit, and Anthropic adds credit to the account as part of your agency's procurement. Each organization is linked to exactly one billing account, and several organizations may share the same one. Usage on [self-managed seat tiers](/docs/government/org-admin/seat-tiers#anthropic-managed-versus-self-managed-tiers) draws directly from the billing account's balance. When the balance runs low, [alerts](/docs/government/org-admin/billing#billing-account) are emailed to an organization's owners, or to tenant administrators if it has no owners.
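
The relationship between accounts, organizations, and alert recipients can be pictured as a small data model. This is an illustrative sketch, not a product API: the class and function names, the sample organizations and addresses, and the use of integer cents are all hypothetical.

```python
from dataclasses import dataclass, field


@dataclass
class BillingAccount:
    """Hypothetical funding pool. Storing the balance in cents is an assumption."""
    balance_cents: int


@dataclass
class Organization:
    """Hypothetical organization, linked to exactly one billing account."""
    name: str
    account: BillingAccount
    owners: list[str] = field(default_factory=list)


def record_self_managed_usage(org: Organization, cost_cents: int) -> None:
    # Self-managed usage draws directly from the linked account's balance.
    org.account.balance_cents -= cost_cents


def alert_recipients(org: Organization, tenant_admins: list[str]) -> list[str]:
    # Owners receive low-balance alerts; tenant admins do if there are no owners.
    return org.owners if org.owners else tenant_admins


# Two hypothetical organizations share one account.
shared = BillingAccount(balance_cents=100_000)
research = Organization("research", shared, owners=["owner@example.gov"])
operations = Organization("operations", shared)

record_self_managed_usage(research, 25_000)
print(operations.account.balance_cents)  # 75000
print(alert_recipients(operations, ["admin@example.gov"]))  # ['admin@example.gov']
```

Because both organizations point at the same account, spending by one lowers the balance available to the other.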

A **spend cap** limits how much one organization can spend from its billing account in a 5-hour or 7-day window.

* **What a cap counts.** Spend caps apply to usage on self-managed seat tiers. Usage on Anthropic-managed seat tiers is covered by the seat price rather than drawn from the account balance, so it is not counted against a cap.
* **Who is affected.** An organization that hits a spend cap does not affect other organizations on the same account. An account that runs out of balance stops usage on self-managed tiers in every organization linked to it.
* **Who sets caps.** Spend caps are set by tenant administrators. Organization owners can see their own caps on their organization's [Billing](/docs/government/org-admin/billing) page, but cannot change them.
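
The difference in scope between a spend cap and an empty account can be sketched as follows. The names, tier labels, result strings, amounts, and order of checks are hypothetical, and the sketch simplifies to a single cap window.

```python
from dataclasses import dataclass
from typing import Optional


@dataclass
class Account:
    balance_cents: int  # shared by every organization on the account


@dataclass
class Org:
    account: Account
    cap_cents: Optional[int]  # one window only (simplification); None means no cap
    spent_cents: int = 0      # counted per organization


def charge(org: Org, tier: str, cost_cents: int) -> str:
    """Hypothetical admission check; the order of the checks is an assumption."""
    if tier == "anthropic-managed":
        # Covered by the seat price: no draw on the balance, not counted toward a cap.
        return "allowed"
    if org.account.balance_cents <= 0:
        return "refused: account balance"  # applies to every organization on it
    if org.cap_cents is not None and org.spent_cents >= org.cap_cents:
        return "refused: spend cap"  # applies to this organization only
    org.account.balance_cents -= cost_cents
    org.spent_cents += cost_cents
    return "allowed"


shared = Account(balance_cents=3_000)
capped = Org(shared, cap_cents=1_000)
uncapped = Org(shared, cap_cents=None)

print(charge(capped, "self-managed", 1_000))     # allowed
print(charge(capped, "self-managed", 500))       # refused: spend cap
print(charge(uncapped, "self-managed", 2_000))   # allowed
print(charge(uncapped, "self-managed", 100))     # refused: account balance
print(charge(capped, "anthropic-managed", 100))  # allowed
```

In this sketch, the uncapped organization keeps spending after its neighbor reaches a cap and stops only when the shared balance is gone.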

## Setting a spend cap

In a billing account's **Spend caps** section, click an organization's row to expand the editor, enter a dollar amount for the **5-hour cap**, the **7-day cap**, or both, and click **Save caps**.

* Leave a cap blank for no limit on that window.
* Both caps apply at the same time. Once either cap is reached, the organization's requests billed to the account are refused until that window resets.
* A cap of \$0 refuses the organization's requests billed to the account until you raise or clear the cap.
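
These three rules can be combined into one check. A minimal sketch, assuming that a blank cap is represented as `None`, that amounts are in cents, and that "reached" means usage is greater than or equal to the cap; the function names are hypothetical.

```python
from typing import Optional


def cap_reached(used_cents: int, cap_cents: Optional[int]) -> bool:
    # A blank cap (None) never limits the window.
    # Treating "reached" as used >= cap is an assumption.
    return cap_cents is not None and used_cents >= cap_cents


def caps_admit(
    used_5h: int, cap_5h: Optional[int],
    used_7d: int, cap_7d: Optional[int],
) -> bool:
    """Hypothetical check: admit a request only if neither cap is reached."""
    return not (cap_reached(used_5h, cap_5h) or cap_reached(used_7d, cap_7d))


print(caps_admit(2_000, None, 9_000, None))      # True: both caps blank
print(caps_admit(1_000, 5_000, 20_000, 20_000))  # False: 7-day cap reached
print(caps_admit(0, 0, 0, None))                 # False: a $0 cap refuses at zero usage
```

Under this reading, a blank cap and a \$0 cap are opposites. A window reset returns usage to zero, which still meets a \$0 cap, so only raising or clearing that cap admits requests again.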

Changes take effect immediately. Raising or clearing a cap admits the organization's next request. Lowering a cap below the organization's current window usage refuses its next request until the window resets.
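
One way to picture this timing is that each request is compared against the cap's current value, while usage already recorded in the window carries over. The sketch below models a single window under that assumption; the class name and amounts are hypothetical.

```python
from dataclasses import dataclass
from typing import Optional


@dataclass
class CapWindow:
    """Hypothetical single cap window; amounts in cents are an assumption."""
    cap_cents: Optional[int]
    used_cents: int

    def admits(self) -> bool:
        # Reads the current cap on every call, so an edit applies to the next request.
        return self.cap_cents is None or self.used_cents < self.cap_cents


window = CapWindow(cap_cents=5_000, used_cents=4_000)
print(window.admits())  # True: $40 used of a $50 cap

window.cap_cents = 3_000  # lower the cap below current usage
print(window.admits())  # False

window.cap_cents = 6_000  # raise the cap above current usage
print(window.admits())  # True

window.cap_cents = 3_000  # lower it again
window.used_cents = 0     # the window resets
print(window.admits())  # True
```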