# Identity and access
Source: https://claude.com/docs/government/tenant-admin/identity-and-access

Verify domains, connect single sign-on and SCIM, write the routing rules that place people in organizations, and look up what a sign-in error page means.

> **Who this is for:** Tenant administrators who connect the deployment to their agency's identity provider and control which organization each person belongs to.

Identity and access are configured once here and shared by every organization in your tenant.

> [!NOTE]
>
> These cases are covered on other pages:
>
> * **Setting up a new tenant**: see [Tenant setup wizard](/docs/government/tenant-admin/setup-wizard)
> * **Mapping directory groups to seat tiers and roles**: see [Group mappings](/docs/government/org-admin/provisioning)

## Domains

Claude for Government routes users to your tenant by the domain of their email address, so at least one domain must be verified before members can sign in. While Anthropic is finishing initial setup of your tenant, or if Anthropic has deactivated it, sign-in is disabled for everyone, and only Anthropic can change that. If a tenant administrator can sign in, initial setup is finished.

Your tenant can have more than one domain, and a verified domain can belong to only one tenant. However many domains are verified here, your tenant has one set of [admin portals](/docs/government/tenant-admin/overview#tenants-and-organizations), and the [routing rules](#routing-rules) decide which organization each person joins.

Domains that Anthropic registered on your behalf during onboarding are already verified. To add one yourself, enter the domain in the **Claim a domain** field and click **Claim**. The page shows a DNS TXT record to publish on that domain. Once the record is live, click **Verify now** to make the domain active.

> [!WARNING]
>
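> Verify the domain of your own email address first, or you can lose access: once any domain is verified, an [emailed sign-in link](#emailed-sign-in-link) must be requested with an address on a verified domain. If your agency doesn't own the domain of your address, contact your Anthropic representative before you verify any domain.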

* **Verification delay.** DNS changes take time to propagate, so try again shortly if verification does not succeed on the first attempt.
* **After verification.** Keep the DNS TXT record in place while you are using Claude for Government.
* **Subdomains.** A subdomain is a separate domain, so verifying `example.gov` doesn't cover email addresses at `sub.example.gov`.
* **Removal.** To withdraw an unverified claim, click **Withdraw** next to it. To remove a verified domain, contact Anthropic.
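
To check whether the TXT record is visible before you click **Verify now**, you can query DNS yourself. This is a minimal sketch that assumes the `dig` command is installed; the function names are hypothetical, and the record name and value are whatever the page showed you after **Claim**.

```python
import shlex
import subprocess


def parse_txt_output(output: str) -> list[str]:
    """Turn `dig +short TXT` output into one string per record."""
    # dig prints a long record as several quoted chunks on one line; rejoin them.
    return ["".join(shlex.split(line)) for line in output.splitlines() if line.strip()]


def txt_record_visible(name: str, expected: str) -> bool:
    """Report whether `expected` is published as a TXT record on `name`."""
    # Assumption: `dig` is on PATH and uses this machine's default resolver.
    result = subprocess.run(
        ["dig", "+short", "TXT", name],
        capture_output=True, text=True, check=True,
    )
    return expected in parse_txt_output(result.stdout)
```

Your resolver may see the record earlier or later than the verification check does, so a `True` result here is a good sign rather than a guarantee.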

## Single sign-on

Members sign in through your agency's identity provider (for example, Microsoft Entra, Okta, or ADFS), which must support SAML 2.0 or OpenID Connect (OIDC). To connect single sign-on, you need a [verified domain](#domains) and a tenant administrator whose email address is on a verified domain. If you have no such administrator, [add one by email address](/docs/government/tenant-admin/admins#adding-a-tenant-administrator) and have them sign in before you connect.

You register Claude for Government as an application in your identity provider, then enter your provider's connection details here. Once the provider is connected, sign-ins are redirected to it. A second sign-in from the same browser within a few minutes, such as connecting Claude Desktop right after signing in on the web, may not be redirected again.

Only one protocol is active at a time. Use the **OIDC** and **SAML** tabs to switch between the two forms; saving one replaces the other.

> [!WARNING]
>
> Saving a new single sign-on configuration takes effect immediately and applies to everyone, including you. After saving, select **Test sign-in** to check the connection with your own account while you stay signed in. If single sign-on fails, Primary Owners and tenant administrators can use the [emailed sign-in link](#emailed-sign-in-link).

### Register in your identity provider

Copy the following values from the card into your identity provider when you create the application there:

* **Redirect URI / ACS URL** is where your identity provider sends the user back after authentication. The same value is used whether you choose OIDC (where it's called the Redirect URI) or SAML (where it's called the Assertion Consumer Service URL).
* **SP Entity ID / Audience** is the unique identifier your identity provider uses to recognize this application. Providers label this field differently; it may appear as Identifier, Entity ID, or Audience URI.

For SAML, **More values your IdP may ask for** lists the remaining details some providers request. After you save a SAML connection, an **SP metadata URL** appears alongside these values.

### Connect with OIDC

If your identity provider supports OpenID Connect, fill in the OIDC section:

* **Client ID** is the application ID your identity provider assigned when you registered the app.
* **Client secret** is the secret your identity provider generated for that application. It is stored securely and never shown again after you save.
* **Authorization URL**, **Token URL**, **Issuer**, and **JWKS URL** are your identity provider's OIDC endpoints. Copy them exactly from your provider's OpenID Connect discovery document, whose address ends in `/.well-known/openid-configuration`. For Microsoft Entra, the Issuer ends in `/v2.0`.
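
The four endpoint fields correspond to standard keys in the OpenID Connect discovery document. The sketch below reads them out so you can copy them exactly; the function names are hypothetical, and it assumes your provider's discovery document is reachable without authentication.

```python
import json
from urllib.request import urlopen

# Form field on the OIDC tab -> key in the discovery document.
FIELD_KEYS = {
    "Authorization URL": "authorization_endpoint",
    "Token URL": "token_endpoint",
    "Issuer": "issuer",
    "JWKS URL": "jwks_uri",
}


def oidc_fields(document: dict) -> dict[str, str]:
    """Pick out the values to paste into the OIDC form, unchanged."""
    missing = [key for key in FIELD_KEYS.values() if key not in document]
    if missing:
        raise ValueError(f"discovery document lacks: {', '.join(missing)}")
    return {label: document[key] for label, key in FIELD_KEYS.items()}


def fetch_discovery(url: str) -> dict:
    """Download the document at .../.well-known/openid-configuration."""
    # Assumption: the URL is public and needs no credentials.
    with urlopen(url, timeout=10) as response:
        return json.load(response)
```

Call `oidc_fields(fetch_discovery(url))` with your provider's discovery address. The values are deliberately not trimmed or normalized, because a dropped trailing slash changes the Issuer.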

### Connect with SAML

If your identity provider uses SAML, fill in the SAML section instead. Your provider must sign the SAML assertion, not only the response.

* **IdP metadata XML** is the federation metadata document for your identity provider. Download the XML file from your provider and paste the full document into the field. The metadata is read from what you paste; it is never fetched from a URL. When your identity provider rotates its signing certificate, download the new metadata XML, paste it into the **IdP metadata XML** field, and click the **Update** button.

Once SAML is active, the card shows the Entity ID and SSO URL extracted from your metadata so you can confirm the connection is pointing where you expect.
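
To know what the card should show, you can read the same values from the metadata file before you paste it. This sketch assumes the file holds a single `EntityDescriptor` at its root; the function name is hypothetical. It also fingerprints the signing certificates, which helps confirm that a rotated certificate is in the new file.

```python
import base64
import hashlib
import xml.etree.ElementTree as ET

NS = {
    "md": "urn:oasis:names:tc:SAML:2.0:metadata",
    "ds": "http://www.w3.org/2000/09/xmldsig#",
}


def summarize_metadata(xml_data: bytes) -> dict:
    """Return the entity ID, SSO URLs, and signing-certificate fingerprints."""
    root = ET.fromstring(xml_data)
    # Assumption: the root element is one EntityDescriptor for the IdP.
    idp = root.find("md:IDPSSODescriptor", NS)
    if idp is None:
        raise ValueError("no IDPSSODescriptor found")

    fingerprints = []
    for key in idp.findall("md:KeyDescriptor", NS):
        # A KeyDescriptor with no `use` attribute also applies to signing.
        if key.get("use", "signing") != "signing":
            continue
        for cert in key.findall(".//ds:X509Certificate", NS):
            der = base64.b64decode("".join((cert.text or "").split()))
            fingerprints.append(hashlib.sha256(der).hexdigest())

    return {
        "entity_id": root.get("entityID"),
        "sso_urls": {
            service.get("Binding"): service.get("Location")
            for service in idp.findall("md:SingleSignOnService", NS)
        },
        "signing_cert_sha256": fingerprints,
    }
```

Metadata often lists one SSO URL per binding, so compare the card's SSO URL against all of them.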

### Attribute mapping (advanced)

Open the **Attribute mapping** panel in the OIDC or SAML section if the email, first-name, or last-name fields arrive under different names than the defaults. For OIDC the defaults are the standard `email`, `given_name`, and `family_name` claims; for SAML the email default covers the common attribute names, and the name defaults are `firstName` and `lastName`.

Claude for Government identifies a person at single sign-on from what your identity provider returns, not from the email address they type, so typing an alias doesn't create a second account. A separate identity in your identity provider that has its own email address gets its own account when your [routing rules](#routing-rules) place it.

### Where sign-in starts

People start sign-in from a Claude app, such as Claude Desktop (**Sign in with your organization**), or from the web portal in a browser, and Claude for Government then sends them to your identity provider. Starting from the application's tile in your provider's app portal (such as Microsoft My Apps), or from a sign-in test in your provider's admin console, is not supported.

### Emailed sign-in link

There is no local break-glass account or stored password. Primary Owners and [tenant administrators](/docs/government/tenant-admin/admins) can sign in to the web portal without single sign-on, whether or not it is connected: they request a single-use link with **Email me a sign-in link** on the web portal's sign-in page.

Until your tenant has a verified domain, only tenant administrators can get a link. Once it has one, request the link with an address on one of your tenant's [verified domains](#domains). The **Check your email** page appears whether or not a link is sent.
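
Because the confirmation page looks the same either way, it can help to work out in advance whether a link will be sent. The sketch below restates the conditions in this section; the function and parameter names are hypothetical.

```python
def gets_sign_in_link(
    email: str,
    is_tenant_admin: bool,
    is_primary_owner: bool,
    verified_domains: set[str],
) -> bool:
    """Model of who is eligible for the emailed sign-in link."""
    if not verified_domains:
        # Before any domain is verified, only tenant administrators qualify.
        return is_tenant_admin
    domain = email.rsplit("@", 1)[-1]
    return (is_tenant_admin or is_primary_owner) and domain in verified_domains


# An administrator on an unverified domain qualifies only until a domain is verified.
print(gets_sign_in_link("admin@other.gov", True, False, set()))            # True
print(gets_sign_in_link("admin@other.gov", True, False, {"example.gov"}))  # False
```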

## SCIM provisioning

Video: Directory sync (SCIM) and group mappings (1 min 36 s). Narrated with an AI-generated voice, with on-screen captions.

[Transcript](/docs/government/video-walkthroughs#directory-sync-scim-and-group-mappings)

SCIM is the standard protocol identity providers use to push users and groups to a connected service automatically, so that accounts are created, updated, and deactivated in step with your agency's directory. People join your tenant either by signing in or through your directory, so connecting SCIM is optional; without it, accounts are created the first time people sign in. With SCIM connected, a person your directory has never sent still gets an account the first time they sign in, if a [sign-in rule](#sign-in-rules) covers them.

[Provisioning rules](#provisioning-rules-scim), [group mappings](/docs/government/org-admin/provisioning), and [group-specific settings](/docs/government/config/overview#group-specific-settings) need SCIM, because they act on the [directory groups](#directory-groups) your identity provider pushes. Model access and usage limits come from each person's [seat tier](/docs/government/org-admin/seat-tiers), which an organization owner can assign on the [Users](/docs/government/org-admin/users) page without SCIM.

### Connect your directory

SCIM provisioning is configured entirely from this page, with no action needed from Anthropic. You need at least one [verified domain](#domains) before you can generate a SCIM token.

* **SCIM base URL** is the address your identity provider pushes user and group updates to. Paste this value into your identity provider's provisioning settings, where Microsoft Entra calls it the *Tenant URL* and Okta calls it the *SCIM connector base URL*.
* **SCIM secret token** is the bearer token your identity provider uses to authenticate to the SCIM base URL. Click **Generate token** to create one, then paste the value into your identity provider's *Secret Token* (or equivalent) field.

> [!WARNING]
>
> The full token value is shown **only once**, immediately after you create it. Copy it into your identity provider before clicking **Done**. If you lose the value, generate a new token and revoke the old one.

Afterward the token table shows only a short hint (the last few characters) of each token. You can keep more than one token active at a time, which lets you rotate without an outage: generate a new token, update your identity provider to use it, confirm a sync succeeds, and then revoke the old one. Revoking a token takes effect immediately.

### Existing accounts when you connect SCIM

Connecting SCIM keeps existing accounts, so there is no need to delete an account first. A directory entry links to the account with the same email address when a [provisioning rule](#provisioning-rules-scim) names that person's organization or, at the latest, at their next sign-in once they are in an organization.

A deactivation in your directory reaches the account only once it is linked. Until then, while the account is active, your directory's request to deactivate or delete that user, or to change their email address, is refused with a 409 error. Have your directory resend the request once the account is linked or, for someone who has left, once an Owner has [deactivated the account](/docs/government/org-admin/users#deactivated-users).
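
The 409 condition can be summarized as a small predicate, which may help when reading provisioning logs. It is a sketch of the behavior described here for a directory entry that matches an existing account; the operation names and the function name are hypothetical.

```python
# Hypothetical labels for the three kinds of request that can be refused.
GUARDED_OPERATIONS = {"deactivate", "delete", "change_email"}


def refused_with_409(operation: str, linked: bool, account_active: bool) -> bool:
    """Model: a guarded request fails while the account is active and unlinked."""
    return operation in GUARDED_OPERATIONS and account_active and not linked


print(refused_with_409("deactivate", linked=False, account_active=True))   # True
# Resend the request once the account is linked or an Owner has deactivated it.
print(refused_with_409("deactivate", linked=True, account_active=True))    # False
print(refused_with_409("deactivate", linked=False, account_active=False))  # False
```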

Have your identity provider send, as the primary SCIM email, the address each person signs in with. A new entry with a different address creates a second account once a provisioning rule places it, and a deactivation in your directory doesn't reach the account they use. For users managed by your directory, the email address shown in Claude for Government is kept in step with your directory, and the sign-in token's email is ignored.

### Directory groups

Once your identity provider has pushed groups over SCIM, they appear here with their member counts. The order you set here is the priority used for group-level configuration on the [Config](/docs/government/config/overview#group-specific-settings) page and for [seat-tier mappings](/docs/government/org-admin/provisioning#how-mappings-are-applied). Reordering groups can change the seat tier of members who belong to more than one group mapped to a seat tier in their organization, without waiting for the next directory sync.

## Routing rules

Video: Organizations, seats, and routing rules (1 min 37 s). Narrated with an AI-generated voice, with on-screen captions.

[Transcript](/docs/government/video-walkthroughs#organizations-seats-and-routing-rules)

A **routing rule** is an instruction of the form "if a person matches this condition, place them in this organization." A new person whom no routing rule matches is refused: there is no default organization and no fallback. To send people to an organization by group, use a [provisioning rule](#provisioning-rules-scim). Before you remove or reorder a sign-in rule, read [When rules move people](#when-rules-move-people).

Sign-in also refuses a new person whose email domain isn't one of your tenant's [verified domains](#domains).

A person can arrive by signing in or through your directory, and each way has its own rule list:

* **Sign-in rules** run each time a person signs in.
* **Provisioning rules** run when your directory creates or updates someone through SCIM. They match on synced directory groups, and a change takes effect after you save it, without waiting for the next directory sync.

Until at least one rule is added, no new person can sign in, and a banner on the page says that no routing rules are configured.

### Sign-in rules

An **email domain** rule matches the domain of the user's email address exactly. You choose from your tenant's verified domains; you cannot type an arbitrary domain.

To place people by **group**, use a [provisioning rule](#provisioning-rules-scim).

Rules are evaluated from top to bottom, and the first match wins. Only one rule can exist for any given condition. Each rule shows a status line with diagnostics:

* **Last matched** (or **Never matched**) tells you when the rule most recently matched someone.
* A **target deactivated** badge means the rule points at an organization that has been deactivated. The rule is skipped during evaluation.
* A **stale value** badge means the condition refers to something that no longer exists, such as a domain removed from your verified list. The rule is skipped during evaluation.

### Provisioning rules (SCIM)

The console shows this section once SCIM is connected. Provisioning rules match on **directory groups** that your identity provider has synced, and decide which organization a user is placed in when your directory provisions or updates them. You choose groups from the synced list; a group that hasn't synced yet won't appear in the picker.

Provisioning rules work the same way as sign-in rules: they're an ordered list, the first match wins, and only one rule can exist per group. Adding, reordering, or removing provisioning rules can move already-placed users.

A provisioning rule doesn't place an account that is in no organization. Your tenant's first administrator starts that way, able to use the admin portal but not Claude, and so does an administrator [added by email address](/docs/government/tenant-admin/admins#adding-a-tenant-administrator).

A [sign-in rule](#sign-in-rules) for the administrator's email domain does place them, but it applies to everyone on that domain who signs in while the rule exists: a person with no account gets one in the rule's organization, and a member of another organization whom your directory doesn't manage [moves to it](#when-rules-move-people). Removing the rule undoes neither change. To limit these side effects, add the rule, have the administrator sign out and back in, and then remove the rule. Alternatively, contact Anthropic to place the administrator.

### Add and remove rules

To add a rule, choose the match type (for sign-in rules), pick the value, choose the target organization, and click **Add rule**. New rules are added at the bottom of the list; reorder after adding if you need a different priority. To remove a rule, click **Remove** next to it and confirm.

### When rules move people

A move ends the person's active sessions. It doesn't revoke [admin API keys](/docs/government/org-admin/admin-api-keys) they created. They lose their seat and role in the organization they leave, join the new one as a User or in the role its group mappings give them, and are reseated according to its available seats. Their account itself is kept. Because the Claude desktop app stores conversations on each person's own device, a move does not affect desktop chat history. See [Data storage and retention](/docs/government/security/security-and-data-handling#data-storage-and-retention).

Because sign-in rules run every time, a rule change has these effects on people who already exist:

* If a person now matches a rule that points to a different organization, they are moved on their next sign-in, unless another case in this list applies.
* If a person is a [Primary Owner](/docs/government/org-admin/users#understanding-roles) of their organization, they are moved only when they are also a [tenant administrator](/docs/government/tenant-admin/admins) and that organization has another active Primary Owner.
* Removing an identity provider group rule (listed as **Anyone with IdP group**), or moving it lower, can move people already in its organization at their next sign-in.
* If a person no longer matches any rule (for example, you removed the only rule that covered them), they keep their current organization and can still sign in. The no-match refusal applies only to people who have no account yet.
* If a person's account is managed by your directory (that is, it was created or linked through SCIM), sign-in rules do **not** move them. Directory-managed accounts are moved only by provisioning rules.

## When someone cannot sign in

### Preview routing

Enter an email address to see how that person would be routed, without changing anything. For a person who already has an account, the preview shows which rule matches them, not [whether they are moved or refused](#when-rules-move-people).

The result lists the rules in order with the outcome for each, for sign-in and, when SCIM is connected, for directory provisioning.

### Unplaced users

* **Rejected sign-ins** lists people who tried to sign in and were turned away, for example because no rule matched them. Each entry shows who tried and when. These records are kept so you can see who's trying and failing to get in. Click **Test in preview** to load that person's email into the preview. Click **Clear** to delete the record, or **Clear all** to remove every entry. Clearing does not block the person; a fresh entry appears if they are refused again.
* **Synced, not routed**, in the **Provisioning rules (SCIM)** section, lists directory entries not yet linked to an account. A new person here can sign in once a sign-in rule covers them or a provisioning rule places them. Someone who already has an account keeps signing in. To place the people in a group, add a provisioning rule that covers it. If someone in the group already has an account in another organization, the rule can [move them](#when-rules-move-people), unless they are a Primary Owner. The rule doesn't place an [account in no organization](#accounts-in-no-organization). People on a domain you haven't verified aren't placed, and people whose mapped tier has no free seats wait for one, as described under [How mappings are applied](/docs/government/org-admin/provisioning#how-mappings-are-applied).

Once a person is placed, their entries in these lists are cleaned up automatically.

### Sign-in error pages

The table shows what a person may see when sign-in fails, and what to do about it.

| What the person sees | What it means | What to do |
| - | - | - |
| "We couldn't find an organization for that email." | The address's domain is not a verified domain of any active tenant. Until Anthropic finishes setting up your tenant, everyone sees this | Verify the domain under [Domains](#domains). If no administrator can sign in, contact your Anthropic representative |
| "Single sign-on isn't configured for your organization yet." | The domain is verified, but no identity provider is connected | Connect [single sign-on](#single-sign-on). Primary Owners and tenant administrators can use the [emailed link](#emailed-sign-in-link) |
| **Almost there**: "You signed in successfully, but you haven't been added to an organization yet." | Your identity provider signed them in, but no routing rule matched, or the rule's organization is deactivated | Find them under **Rejected sign-ins** and add a [rule](#routing-rules) that covers them |
| **Signed in with a different account** | Your identity provider returned a different address from the one they typed | They can continue as the returned address. If sign-in then finds no organization, verify that address's domain, or correct the address your provider sends |
| **Email address missing** | Your identity provider didn't send an email address | Add an email attribute or claim in your identity provider, or name it under [Attribute mapping](#attribute-mapping-advanced) |
| **Account deactivated** | Their account or directory entry is deactivated | Reactivate them: see [Deactivated users](/docs/government/org-admin/users#deactivated-users). If you can't, contact your Anthropic representative |
| "Invalid signature in response from identity provider" | Your provider doesn't sign the assertion (required once you save the SAML section), or its signing certificate expired or isn't the one in your saved metadata | For an unsigned assertion, set your provider to sign it; no change is needed in Claude for Government. Otherwise renew the certificate if it expired, then paste the new metadata under [Connect with SAML](#connect-with-saml) |
| "Login timeout. Please sign in again." | A SAML response that arrives outside its validity period, or names the wrong audience, can produce this page right after the person signs in at your provider | Check the clock on each identity provider server you run, and set the audience in your provider to your [**SP Entity ID / Audience**](#register-in-your-identity-provider) |
| **Sign-in not completed** | The sign-in was canceled, or the exchange with your identity provider failed | Run **Test sign-in**, which names the likely cause |
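
For the invalid-signature and login-timeout pages, inspecting a captured SAML response can narrow down the cause. This sketch assumes Python 3.11 or later and an already base64-decoded response with an unencrypted assertion; the function name is hypothetical. It checks only that a signature is present on the assertion, not that the signature is valid.

```python
import xml.etree.ElementTree as ET
from datetime import datetime

NS = {
    "saml": "urn:oasis:names:tc:SAML:2.0:assertion",
    "ds": "http://www.w3.org/2000/09/xmldsig#",
}


def diagnose_response(xml_data: bytes, sp_entity_id: str, now: datetime) -> list[str]:
    """List likely problems; `now` must be timezone-aware."""
    assertion = ET.fromstring(xml_data).find("saml:Assertion", NS)
    if assertion is None:
        # Assumption: encrypted assertions are out of scope for this check.
        return ["no unencrypted assertion found"]

    problems = []
    # The signature must be on the assertion itself, not only on the response.
    if assertion.find("ds:Signature", NS) is None:
        problems.append("assertion is not signed")

    conditions = assertion.find("saml:Conditions", NS)
    if conditions is None:
        return problems + ["assertion has no Conditions"]

    audiences = [(a.text or "").strip() for a in conditions.iterfind(".//saml:Audience", NS)]
    if sp_entity_id not in audiences:
        problems.append("audience does not match the SP Entity ID")

    not_before = conditions.get("NotBefore")
    not_on_or_after = conditions.get("NotOnOrAfter")
    if not_before and now < datetime.fromisoformat(not_before):
        problems.append("not yet valid (check the provider's clock)")
    if not_on_or_after and now >= datetime.fromisoformat(not_on_or_after):
        problems.append("expired (check the provider's clock)")
    return problems
```

Pass the time the sign-in was attempted as `now`; a captured response checked later will usually appear expired.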