# Organizations
Source: https://claude.com/docs/government/tenant-admin/organizations

See every organization in your tenant, open an organization's admin view, add an organization and get it ready for people, and copy user email addresses.

> **Who this is for:** Tenant administrators who create and oversee the organizations within their agency's deployment.

## How organizations work

An **organization** is a workspace that holds a set of users, a set of seats, its own spend caps, and its own product settings. A user never belongs to more than one organization at a time, and each organization is linked to exactly one **billing account** (the credit and seat pool that funds it). Organizations share the tenant's sign-in and provisioning setup.
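
The two rules above (one organization per user, one billing account per organization) can be pictured as a small data model. This is a minimal sketch for illustration only. The class names, fields, and email address are hypothetical and aren't part of any Claude for Government API.

```python
from dataclasses import dataclass, field


# Hypothetical model for illustration; not a product API.
@dataclass
class BillingAccount:
    name: str


@dataclass
class Organization:
    name: str
    billing_account: BillingAccount  # exactly one per organization


@dataclass
class Tenant:
    # One entry per user, so a user can't be in two organizations at once.
    membership: dict[str, Organization] = field(default_factory=dict)

    def place(self, email: str, org: Organization) -> None:
        """Put a user in an organization, replacing any earlier membership."""
        self.membership[email] = org

    def members(self, org: Organization) -> list[str]:
        """Return the sorted email addresses of the organization's users."""
        return sorted(e for e, o in self.membership.items() if o is org)


account = BillingAccount("Agency account")
research = Organization("Research", account)
operations = Organization("Operations", account)  # shares the same account

tenant = Tenant()
tenant.place("ana@agency.example", research)
tenant.place("ana@agency.example", operations)  # moves the user

print(tenant.members(research))    # []
print(tenant.members(operations))  # ['ana@agency.example']
```

In this sketch, placing a user in a second organization moves them rather than adding a second membership, while two organizations can still point at the same billing account.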

> [!NOTE]
>
> Which organization a user joins isn't controlled on this page. You set that with the routing rules on the [Identity and access](/docs/government/tenant-admin/identity-and-access) page.

## The organization list

Click an organization's name to open its organization admin view. In that view, you act as an Owner of the organization and can manage its users, seats, and settings. Unless the organization [manages its own billing account](/docs/government/org-admin/billing#seats), you can also grant or remove its [Primary Owner role](/docs/government/org-admin/users#understanding-roles) on its **Users** page.

To email everyone in your tenant, or in one organization, click **Copy user email addresses** at the top of the page. The page that opens lists the email addresses of everyone except deactivated users, for the whole tenant and for each organization.

## Adding an organization

Expand the **Add organization** section to create a new organization. You'll provide the following:

* **Name** is what the organization will be called. To rename an organization, contact Anthropic.
* **Primary Owner email (optional)** creates an account for the organization's first [Primary Owner](/docs/government/org-admin/users#understanding-roles). Use it only for someone who has no account in your tenant yet, at an address on one of your verified domains. No invitation is sent, so let them know [where to sign in](/docs/government/tenant-admin/identity-and-access#where-sign-in-starts). If you leave it blank, you [manage the organization yourself](#the-organization-list). Once people join, you can make one of them Primary Owner on its **Users** page.
* **Billing account** is where the organization's credits and seats come from. Several organizations can share one. Contact Anthropic if the account you need isn't listed, or to change an organization's account later.
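
The conditions on **Primary Owner email** can be written as a short checklist. This is a minimal sketch, not the product's own validation. The function name and addresses are hypothetical. A subdomain is a separate domain, so the domain must match a verified domain exactly.

```python
# Hypothetical pre-check for illustration; not the product's validation logic.
def primary_owner_problems(
    email: str, existing_accounts: set[str], verified_domains: set[str]
) -> list[str]:
    """Return the reasons an address shouldn't be used, or an empty list."""
    address = email.strip()
    if not address:
        return []  # the field is optional, so blank is allowed

    problems = []
    if address in existing_accounts:
        problems.append("already has an account in the tenant")

    # Exact domain match: a subdomain is a separate domain.
    local, at, domain = address.rpartition("@")
    if not (local and at) or domain not in verified_domains:
        problems.append("not on a verified domain")
    return problems


accounts = {"ana@agency.example"}
domains = {"agency.example"}

print(primary_owner_problems("new@agency.example", accounts, domains))  # []
print(primary_owner_problems("ana@agency.example", accounts, domains))
# ['already has an account in the tenant']
print(primary_owner_problems("new@other.example", accounts, domains))
# ['not on a verified domain']
```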

### After you add an organization

The new organization appears in the list immediately, and you can click its name to open its organization admin view. Before people can use it:

* Add a routing rule on the [Identity and access](/docs/government/tenant-admin/identity-and-access) page so that the right people are placed in the new organization when they sign in or are provisioned. A rule can also [move people](/docs/government/tenant-admin/identity-and-access#when-rules-move-people) who are already in another organization.
* Give it seats on the [Seats](/docs/government/tenant-admin/seats) page. If its billing account has no pool of seats, it needs [a seat tier of its own](/docs/government/org-admin/seat-tiers#creating-a-self-managed-tier) instead.
* If you want to limit how much the new organization can spend from its billing account, give it a spend cap on the [Billing](/docs/government/tenant-admin/credits) page. With no cap, the account's balance is the only limit.
* If its people still need to import from Claude for Government Web, [check that the import is enabled](/docs/government/moving-from-web#the-claude-for-government-web-import) in the new organization.
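
The way a spend cap and the account balance combine can be sketched as a small calculation. This is a simplified sketch, not the product's billing logic. The cap is compared with what the organization has spent on self-managed seat tiers in the cap's 5-hour or 7-day window, and all amounts are in dollars. The function name and numbers are hypothetical.

```python
from typing import Optional


# Hypothetical calculation for illustration; not the product's billing logic.
def spendable(balance: int, cap: Optional[int], spent: int) -> int:
    """Return how much more an organization could spend.

    balance: what remains in the billing account
    cap:     the organization's spend cap, or None if it has no cap
    spent:   what the organization has spent against the cap in the current window
    """
    if cap is None:
        return balance  # no cap: the balance is the only limit
    # With a cap, whichever limit is reached first applies.
    return max(0, min(cap - spent, balance))


print(spendable(balance=1000, cap=None, spent=300))  # 1000
print(spendable(balance=1000, cap=500, spent=300))   # 200
print(spendable(balance=100, cap=500, spent=300))    # 100
```

The last case shows that a cap limits spending but doesn't reserve credits: if other organizations draw down a shared account, the balance can run out before the cap is reached.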

## Deactivating an organization

You cannot delete an organization from this page. If an organization is no longer needed, contact Anthropic to have it deactivated. Routing rules that target a deactivated organization stop matching. The users still in it are deactivated with it and cannot sign in. Reactivating the organization later does not necessarily reactivate them.
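
The effects of deactivation can be sketched as state changes. This is a minimal model for illustration only. The classes, functions, and address are hypothetical, and the rule is an email domain rule, which matches the domain of the user's email address exactly.

```python
from dataclasses import dataclass, field


# Hypothetical model for illustration; not a product API.
@dataclass
class User:
    email: str
    active: bool = True


@dataclass
class Organization:
    name: str
    active: bool = True
    users: list[User] = field(default_factory=list)


@dataclass
class RoutingRule:
    domain: str  # an email domain rule matches the address's domain exactly
    target: Organization

    def matches(self, email: str) -> bool:
        # A rule that targets a deactivated organization stops matching.
        return self.target.active and email.endswith("@" + self.domain)


def deactivate(org: Organization) -> None:
    org.active = False
    for user in org.users:
        user.active = False  # remaining users are deactivated with it


ana = User("ana@agency.example")
research = Organization("Research", users=[ana])
rule = RoutingRule("agency.example", research)

deactivate(research)
print(rule.matches(ana.email), ana.active)  # False False
```

Because user status doesn't necessarily follow the organization's, check whether its users are active again after a reactivation instead of assuming they can sign in.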