# Tenant administration
Source: https://claude.com/docs/government/tenant-admin/overview

Manage the settings that apply across your whole agency: organizations, identity and sign-in, seat distribution, and spend caps.

> **Who this portal is for:** Tenant administrators who manage their agency's overall Claude for Government deployment across every organization. If you manage a single organization, see the [Organization administration](/docs/government/org-admin/overview) guide instead.

The tenant admin portal is where you manage what applies to every team using the service: identity, organization routing, seats, spend caps, and tenant-wide product settings.

## Tenants and organizations

For how your tenant, its organizations, and billing accounts fit together, see [How your deployment is organized](/docs/government/overview#how-your-deployment-is-organized).

The [**organization admin**](/docs/government/org-admin/overview#who-can-access-it) portal is where each organization's owners manage that organization's users, seats, and settings. As a tenant administrator, you can open any organization's admin view from the [Organizations](/docs/government/tenant-admin/organizations) page, or use the **Switch to org view** link at the bottom of every tenant admin page.

## Who can use this portal

Only **tenant administrators** can open the tenant admin portal. Tenant administrators are the people listed on the [Admins](/docs/government/tenant-admin/admins) page, and this list is separate from any role someone holds inside an organization. If you need tenant-level access, ask an existing tenant administrator to add you on that page.
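
The following minimal sketch models that separation: access to the tenant admin portal depends only on the tenant administrator list, not on organization roles. The names (`tenant_admins`, `org_roles`, `can_open_tenant_portal`), email addresses, and organization are hypothetical and do not reflect a product API.

```python
# Hypothetical model for illustration only; not the product's implementation.

# The list managed on the Admins page.
tenant_admins = {"ana@agency.example"}

# Roles held inside individual organizations, keyed by (organization, email).
org_roles = {("finance", "ben@agency.example"): "owner"}


def can_open_tenant_portal(email: str) -> bool:
    """Return True only for people on the tenant administrator list."""
    # org_roles is deliberately not consulted: the two lists are separate.
    return email in tenant_admins


print(can_open_tenant_portal("ana@agency.example"))  # True
print(can_open_tenant_portal("ben@agency.example"))  # False
```

In this sketch, `ben@agency.example` owns an organization but cannot open the tenant admin portal until an existing tenant administrator adds that address to the list.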

## Getting set up for the first time

The [setup wizard](/docs/government/tenant-admin/setup-wizard) walks you through configuring a new tenant step by step. To open it, use the **Resume setup** banner, which appears above the navigation until your tenant is fully set up. Add at least one more tenant administrator on the [Admins](/docs/government/tenant-admin/admins) page so that you are not the only person with tenant-level access.

## Pages in this portal

* **[Organizations](/docs/government/tenant-admin/organizations)**: see every organization in your tenant, open any organization's admin view, and create new organizations
* **[Identity and access](/docs/government/tenant-admin/identity-and-access)**: connect [single sign-on](/docs/government/tenant-admin/identity-and-access#single-sign-on), manage the [SCIM provisioning](/docs/government/tenant-admin/identity-and-access#scim-provisioning) token, write the [routing rules](/docs/government/tenant-admin/identity-and-access#routing-rules) that place users into organizations, and find out [why someone cannot sign in](/docs/government/tenant-admin/identity-and-access#when-someone-cannot-sign-in)
* **[Analytics](/docs/government/tenant-admin/analytics)**: see usage and estimated spend by organization, member, product, or model, and download the figures as CSV files
* **[Seats](/docs/government/tenant-admin/seats)**: distribute the seats in each billing account's pool to the organizations that account funds
* **[Billing](/docs/government/tenant-admin/credits)**: see each billing account's balance and set spend caps that limit how much each organization can draw from it
* **[Readiness](/docs/government/tenant-admin/readiness)**: see what is blocking your organizations from using Claude and where each item is resolved
* **[Config](/docs/government/tenant-admin/configuration)**: set product settings that apply to every organization, and optionally lock them so organizations can't override them
* **[Admins](/docs/government/tenant-admin/admins)**: manage who has access to this tenant admin portal
* **Admin API keys**: create and revoke API keys that either [stream audit events](/docs/government/org-admin/compliance-api) to a SIEM or log management system (covering every organization in your tenant, plus tenant-level activity) or [read usage and estimated cost](/docs/government/tenant-admin/usage-keys) across organizations. Where this tab is labeled **Compliance API keys**, its keys stream audit events only
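
The locking behavior described for **Config** can be sketched as a precedence rule. This is a minimal sketch, assuming that an organization's own value replaces an unlocked tenant setting and is ignored for a locked one. The names (`TenantSetting`, `effective_value`) and the setting values are hypothetical and do not reflect a product API.

```python
from dataclasses import dataclass
from typing import Optional


# Hypothetical model for illustration only; not the product's implementation.
@dataclass(frozen=True)
class TenantSetting:
    value: str            # value set by a tenant administrator
    locked: bool = False  # True means organizations can't override it


def effective_value(setting: TenantSetting, org_override: Optional[str] = None) -> str:
    """Return the value that applies to one organization."""
    # A locked setting always wins; with no override, the tenant value also applies.
    if setting.locked or org_override is None:
        return setting.value
    # Assumption: an organization's override replaces an unlocked tenant value.
    return org_override


print(effective_value(TenantSetting("off")))                     # off
print(effective_value(TenantSetting("off"), "on"))               # on
print(effective_value(TenantSetting("off", locked=True), "on"))  # off
```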

Some tabs, such as **Billing**, appear in the navigation only when they are available to your tenant.