# Readiness
Source: https://claude.com/docs/government/tenant-admin/readiness

Readiness checks for your tenant and its organizations: what the checks on domains, routing rules, sign-in failures, and billing mean, and who clears them.

> **Who this is for:** Tenant administrators who are setting up a deployment, or who need to find out why users in any organization are unable to use Claude.

The **Readiness** page shows what is blocking your organizations from using Claude and where each item is resolved. To open it, go to **Settings > Readiness** in the tenant admin portal. Work through it once during initial setup, then return whenever the **Settings** menu shows a notification dot, which means a required step is unfinished.

In each checklist, the first unfinished required step shows why it is blocked. It also either offers a button that takes you to the page where you make the fix, or names who it is waiting on, such as **Waiting on Anthropic**. Other unfinished steps appear under **Also review**, each with its reason. Check these too if people can't use Claude.
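
The way a checklist is split can be modeled in a few lines. This is a minimal sketch, not product code or a Claude API: `Step` and `summarize` are hypothetical names. The required steps in the sample data are placeholders. SCIM provisioning is a step that this page describes as optional.

```python
from dataclasses import dataclass


@dataclass
class Step:
    """Hypothetical model of one checklist step."""
    name: str
    required: bool
    done: bool


def summarize(steps):
    """Return (blocker, also_review, show_dot) for a checklist in display order."""
    unfinished = [s for s in steps if not s.done]
    # The first unfinished required step is the one shown as blocking.
    blocker = next((s for s in unfinished if s.required), None)
    # Every other unfinished step, required or optional, goes under "Also review".
    also_review = [s.name for s in unfinished if s is not blocker]
    # The notification dot means a required step is unfinished.
    show_dot = blocker is not None
    return (blocker.name if blocker else None), also_review, show_dot


steps = [
    Step("Required step A", required=True, done=True),
    Step("Required step B", required=True, done=False),
    Step("Required step C", required=True, done=False),
    Step("Set up SCIM provisioning", required=False, done=False),
]
blocker, also_review, show_dot = summarize(steps)
print(blocker)      # Required step B
print(also_review)  # ['Required step C', 'Set up SCIM provisioning']
print(show_dot)     # True
```

In this model, **Also review** can hold a required step, so clearing the first blocker may not be enough on its own.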

When only Anthropic can complete a step, such as adding credits or reactivating an organization, contact your Anthropic representative to move it forward.

## Tenant-level checks

These checks cover what every organization in your tenant depends on. The table shows what each check means when it is unfinished and who can clear it.

| Check | What it means | Who clears it |
| - | - | - |
| **Register a domain** | Until at least one domain is verified, only tenant administrators can sign in, by [emailed link](/docs/government/tenant-admin/identity-and-access#emailed-sign-in-link). | You, under [Domains](/docs/government/tenant-admin/identity-and-access#domains) |
| **Add a routing rule** | Until at least one rule points at an active organization, people who don't yet have an account are turned away. | You, under [Routing rules](/docs/government/tenant-admin/identity-and-access#routing-rules). If your tenant has no active organization, create one on the [Organizations](/docs/government/tenant-admin/organizations) page first |
| **Fund the billing account** | No billing account linked to an active organization has a positive balance. | Funding is arranged with Anthropic |
| **Configure the seat pool** | No billing account has a seat pool yet, so the [Seats](/docs/government/tenant-admin/seats) page has no seats on Anthropic-managed tiers for you to distribute. Organizations can still give their users seats on any [self-managed seat tiers](/docs/government/org-admin/seat-tiers) they create themselves. | The pool is configured by Anthropic |
| **Set up SCIM provisioning** | No directory is connected. Connecting one is optional. | You, under [SCIM provisioning](/docs/government/tenant-admin/identity-and-access#scim-provisioning) |
| **Review sign-in failures** | People tried to sign in and were turned away. | You, under [Unplaced users](/docs/government/tenant-admin/identity-and-access#unplaced-users) |
| **Fix the identity provider's email attribute** | Sign-in attempts were refused because your identity provider didn't send an email address. | You, in your identity provider's sign-in configuration or under [Attribute mapping](/docs/government/tenant-admin/identity-and-access#attribute-mapping-advanced) |
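
The conditions for the first five checks in the table can be read as simple tests against your tenant's state. The following is a minimal sketch of that reading, not how the page is implemented. All class, field, and function names and all sample values are hypothetical.

```python
from dataclasses import dataclass


@dataclass
class Account:  # hypothetical billing account
    balance: float
    has_seat_pool: bool


@dataclass
class Org:  # hypothetical organization, linked to an account by name
    name: str
    active: bool
    account: str


@dataclass
class Tenant:  # hypothetical snapshot of tenant state
    verified_domains: int
    orgs: list
    accounts: dict
    rule_targets: list  # names of the organizations that routing rules point at
    scim_connected: bool


def unfinished_checks(t):
    """Return the names of unfinished checks, in table order."""
    active = [o for o in t.orgs if o.active]
    active_names = {o.name for o in active}
    finished = {
        "Register a domain": t.verified_domains > 0,
        # A rule counts only if its target organization is active.
        "Add a routing rule": any(n in active_names for n in t.rule_targets),
        # A balance counts only on an account linked to an active organization.
        "Fund the billing account": any(
            t.accounts[o.account].balance > 0
            for o in active
            if o.account in t.accounts
        ),
        "Configure the seat pool": any(a.has_seat_pool for a in t.accounts.values()),
        "Set up SCIM provisioning": t.scim_connected,
    }
    return [name for name, ok in finished.items() if not ok]


tenant = Tenant(
    verified_domains=1,
    orgs=[Org("org-a", True, "main"), Org("org-b", False, "legacy")],
    accounts={"main": Account(0, False), "legacy": Account(500, True)},
    rule_targets=["org-b"],
    scim_connected=False,
)
print(unfinished_checks(tenant))
```

In the sample tenant, a routing rule and a funded account both exist, but both are tied to an inactive organization, so **Add a routing rule** and **Fund the billing account** stay unfinished.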

If your tenant has a single active organization, checks from [that organization's Readiness page](/docs/government/org-admin/readiness#what-the-checks-mean) appear in the same list.

The **Connect single sign-on** check appears only on the [setup wizard](/docs/government/tenant-admin/setup-wizard)'s Finish step. Until you connect your identity provider under [Single sign-on](/docs/government/tenant-admin/identity-and-access#single-sign-on), only Primary Owners and tenant administrators can sign in, by [emailed link](/docs/government/tenant-admin/identity-and-access#emailed-sign-in-link).
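
The domain check and the single sign-on check each limit who can sign in. This minimal sketch shows one way to read them together, assuming both limits apply at once when both steps are unfinished. The function name and role strings are hypothetical.

```python
def sign_in_limited_to(domain_verified, sso_connected):
    """Hypothetical helper: roles still able to sign in by emailed link.

    Returns None when neither of these two limits applies. Other checks,
    such as routing rules, can still turn people away.
    """
    limits = []
    if not domain_verified:
        limits.append({"tenant administrator"})
    if not sso_connected:
        limits.append({"tenant administrator", "Primary Owner"})
    if not limits:
        return None
    # Assumption: when both limits apply, a role must be allowed by both.
    return set.intersection(*limits)


print(sorted(sign_in_limited_to(False, False)))  # ['tenant administrator']
print(sorted(sign_in_limited_to(True, False)))   # ['Primary Owner', 'tenant administrator']
print(sign_in_limited_to(True, True))            # None
```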

## Organizations

When your tenant has more than one active organization, a card lists each one, showing either **Ready** or the step that blocks it.

Expanding a row loads that organization's full checklist inline. The steps are the same ones described on the [organization Readiness page](/docs/government/org-admin/readiness). Buttons in an expanded row act on that row's organization, not on the one you are currently viewing in the organization admin portal.

Deactivated organizations also appear here, with their reactivation status. If an organization's billing account is retired, Anthropic must assign it a new one before it can be reactivated.
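
The status shown for each row can be sketched as a short decision. This is an illustration only: `OrgRow`, `row_status`, and the organization names are hypothetical, and every status string other than **Ready** is a placeholder rather than the text the portal displays.

```python
from dataclasses import dataclass
from typing import Optional


@dataclass
class OrgRow:
    """Hypothetical model of one row in the organizations card."""
    name: str
    active: bool
    blocking_step: Optional[str] = None
    reactivation_status: Optional[str] = None


def row_status(org):
    if org.active:
        # Active organizations show the blocking step, or "Ready" if there is none.
        return org.blocking_step or "Ready"
    # Deactivated organizations appear with their reactivation status.
    return org.reactivation_status


rows = [
    OrgRow("org-a", active=True),
    OrgRow("org-b", active=True, blocking_step="<blocking step>"),  # placeholder step name
    OrgRow("org-c", active=False, reactivation_status="<reactivation status>"),
]
for row in rows:
    print(f"{row.name}: {row_status(row)}")
```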