# Seats
Source: https://claude.com/docs/government/tenant-admin/seats

Divide each billing account's seat pool among the organizations it funds, and see who can change an allocation and why a change is refused.

> **Who this is for:** Tenant administrators who distribute purchased seats to the organizations in their deployment.

## How seats are organized

A **seat** is what entitles one person to use Claude. Every seat belongs to a [**seat tier**](/docs/government/org-admin/seat-tiers#the-tier-list).

Anthropic sets up your [billing accounts](/docs/government/tenant-admin/credits#how-billing-works). Each organization must be linked to exactly one billing account, and several organizations can share the same account. If an account has a pool of seats, you use this page to divide the pool among the organizations the account funds. Organization owners then assign seat tiers to users individually or by [directory group](/docs/government/org-admin/provisioning). Organizations that [create their own seat tiers](/docs/government/org-admin/seat-tiers#creating-a-self-managed-tier) don't need a pool.
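
The relationship between accounts, pools, and organizations can be pictured as a small data model. This is a minimal sketch for reasoning about allocations, not a product API. The classes, the `unallocated` helper, the tier name `"standard"`, and all names and seat counts are hypothetical.

```python
from dataclasses import dataclass, field


# Hypothetical model: these classes are illustrative, not a product API.
@dataclass
class BillingAccount:
    name: str
    pool: dict[str, int] = field(default_factory=dict)  # tier -> seats in the pool


@dataclass
class Organization:
    name: str
    account: BillingAccount  # each organization links to exactly one account
    allocation: dict[str, int] = field(default_factory=dict)  # tier -> seats held


def unallocated(account: BillingAccount, orgs: list[Organization], tier: str) -> int:
    """Return the seats on a tier that no organization on this account holds yet."""
    held = sum(o.allocation.get(tier, 0) for o in orgs if o.account is account)
    return account.pool.get(tier, 0) - held


# Hypothetical data: two organizations share one account, a third uses another.
shared = BillingAccount("shared", {"standard": 100})
separate = BillingAccount("separate", {"standard": 10})
orgs = [
    Organization("org-a", shared, {"standard": 60}),
    Organization("org-b", shared, {"standard": 25}),
    Organization("org-c", separate, {"standard": 10}),
]

print(unallocated(shared, orgs, "standard"))  # 15
```

In this sketch, `org-c` doesn't count against the shared pool because a different account funds it.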

If you need more seats in a pool, or a new tier added to it, contact Anthropic.

## Change seat allocations

On the **Seats** page in the tenant admin portal, edit the number fields under an organization's name and click that organization's **Save**. Changes take effect immediately.

The save is rejected in cases such as these:

* The account's organizations would together hold more seats than the pool has for a tier.
* You try to reduce a tier below the number of people already seated on it in that organization. Ask the organization's owners to unassign people from that tier first, then reduce the allocation.
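
The two cases above can be sketched as a check on one organization's proposed numbers. This is a minimal illustration that covers only those two cases, and the portal may reject a save for other reasons. The `rejection_reasons` function, its messages, the tier name, and the seat counts are hypothetical.

```python
def rejection_reasons(
    pool: dict[str, int],                    # tier -> seats in the account's pool
    allocations: dict[str, dict[str, int]],  # organization -> tier -> seats held
    org: str,                                # organization being edited
    seated: dict[str, int],                  # tier -> people seated in that organization
    proposed: dict[str, int],                # tier -> new number being saved
) -> list[str]:
    """Hypothetical check: return why a save would fail, or an empty list."""
    reasons = []
    for tier, count in proposed.items():
        # Seats on this tier held by the account's other organizations.
        others = sum(a.get(tier, 0) for name, a in allocations.items() if name != org)
        if others + count > pool.get(tier, 0):
            reasons.append(f"{tier}: exceeds the pool")
        if count < seated.get(tier, 0):
            reasons.append(f"{tier}: below people already seated")
    return reasons


# Hypothetical data: the pool is fully allocated, and org-a has 55 people seated.
pool = {"standard": 100}
allocations = {"org-a": {"standard": 60}, "org-b": {"standard": 40}}
seated = {"standard": 55}

for value in (70, 50, 58):
    print(value, rejection_reasons(pool, allocations, "org-a", seated, {"standard": value}))
# 70 ['standard: exceeds the pool']
# 50 ['standard: below people already seated']
# 58 []
```

Under these two rules, `org-a` can hold between 55 seats (the people already seated) and 60 seats (the pool minus what `org-b` holds).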

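To move seats between organizations on the same billing account, lower one organization's allocation and raise the other's. If no unallocated seats remain in the pool, save the reduction first, then the increase. Otherwise the increase would exceed the pool and be rejected.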
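
A minimal sketch of why the order matters when the pool is full, assuming a single tier and checking only the pool limit. The `save` and `move_seats` functions, the organization names, and the seat counts are hypothetical stand-ins for clicking **Save** in the portal.

```python
def save(pool: int, allocation: dict[str, int], org: str, count: int) -> None:
    """Hypothetical stand-in for one Save: reject it if the total would exceed the pool."""
    others = sum(n for name, n in allocation.items() if name != org)
    if others + count > pool:
        raise ValueError("exceeds the pool")
    allocation[org] = count


def move_seats(pool: int, allocation: dict[str, int], src: str, dst: str, n: int) -> None:
    """Reduce the source first so the seats are free, then increase the destination."""
    save(pool, allocation, src, allocation[src] - n)
    save(pool, allocation, dst, allocation[dst] + n)


# Hypothetical data: all 100 seats in the pool are allocated.
pool = 100
allocation = {"org-a": 60, "org-b": 40}

try:
    save(pool, allocation, "org-b", 50)  # increasing first would total 110 seats
except ValueError as err:
    print(err)  # exceeds the pool

move_seats(pool, allocation, "org-a", "org-b", 10)
print(allocation)  # {'org-a': 50, 'org-b': 50}
```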

If an account shows **Managed by** and an organization's name in place of the number fields, that organization's [Primary Owners](/docs/government/org-admin/users#understanding-roles) manage the account's seats.

## Limit a seat tier to some organizations

An organization can place people on a tier from the pool only while it holds seats on that tier. If you can [change the account's seat allocations](#change-seat-allocations), follow these steps for each organization that shouldn't use a tier:

1. If the organization uses the tier, give it enough seats on another tier. Then ask its owners to move their [group mappings](/docs/government/org-admin/provisioning#group-to-seat-tier), the [**New members start here**](/docs/government/org-admin/seats#how-seats-are-assigned-automatically) mark, and [anyone still on the tier](/docs/government/org-admin/users#assigning-a-seat-tier) to the other tier.
2. On the **Seats** page in the tenant admin portal, set the tier to 0 under the organization's name and click that organization's **Save**.
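
The steps above can be sketched as a sequence over one organization's state. This is an illustration of the order of operations only: in practice the organization's owners make the moves and you change the allocation in the portal. The `OrgSeats` class, the `remove_tier` function, the tier names, and the sample data are hypothetical.

```python
from dataclasses import dataclass


# Hypothetical model of one organization's seat settings, not a product API.
@dataclass
class OrgSeats:
    allocation: dict[str, int]      # tier -> seats held
    members: dict[str, str]         # person -> tier
    group_mappings: dict[str, str]  # directory group -> tier
    new_member_tier: str            # tier marked "New members start here"


def remove_tier(org: OrgSeats, old: str, new: str) -> None:
    """Move everything from the old tier to the new one, then set the old tier to 0."""
    # Step 1: the new tier needs room for its current members plus everyone moving.
    needed = sum(1 for tier in org.members.values() if tier in (old, new))
    if org.allocation.get(new, 0) < needed:
        raise ValueError(f"allocate at least {needed} seats on {new} first")

    # Step 1, continued: move group mappings, the new-member mark, and people.
    org.group_mappings = {g: new if t == old else t for g, t in org.group_mappings.items()}
    if org.new_member_tier == old:
        org.new_member_tier = new
    org.members = {p: new if t == old else t for p, t in org.members.items()}

    # Step 2: nobody is seated on the old tier now, so it can go to 0.
    org.allocation[old] = 0


org = OrgSeats(
    allocation={"tier-a": 2, "tier-b": 3},
    members={"ana": "tier-a", "ben": "tier-a", "cy": "tier-b"},
    group_mappings={"analysts": "tier-a"},
    new_member_tier="tier-a",
)
remove_tier(org, "tier-a", "tier-b")
print(org.allocation)  # {'tier-a': 0, 'tier-b': 3}
```

Setting the tier to 0 comes last because a save that reduces a tier below the number of people seated on it is rejected.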

The organization's owners can still see the tier, listed among the [tiers that the organization has no seats on](/docs/government/org-admin/seat-tiers#the-tier-list).

## How seats affect new users

A new person placed in an organization by a routing rule on the [Identity and access](/docs/government/tenant-admin/identity-and-access) page can be given a seat automatically. See [How seats are assigned automatically](/docs/government/org-admin/seats#how-seats-are-assigned-automatically).