# Tenant setup wizard
Source: https://claude.com/docs/government/tenant-admin/setup-wizard

Set up a new tenant in order: verify a domain, connect single sign-on, add an organization, give it seats, and add the routing rule that lets people sign in.

> **Who this is for:** Tenant administrators who have just been given access to a new Claude for Government deployment and need to get it ready for the rest of their agency.

The setup wizard walks you through the things that need to be in place before everyone else can use Claude: a verified email domain, a connection to your identity provider, at least one organization, seats for that organization, and a routing rule that places people in it.

Before single sign-on is connected, you sign in with a single-use link that the sign-in page emails to you on request. See [Emailed sign-in link](/docs/government/tenant-admin/identity-and-access#emailed-sign-in-link). Until the required steps are complete, a **Resume setup** banner appears at the top of the tenant admin pages, and its button opens the wizard. If you land in another view, use the footer links to reach the tenant view.

Every step in the wizard edits the same settings as the matching page in the full admin portal. You can leave the wizard at any point by selecting **Continue later**.

## Wizard steps

### Welcome step

The first step is a read-only summary of what Anthropic has already set up for you. If a detail looks wrong (for example, the tenant name is misspelled), contact Anthropic before going further, because the tenant name cannot be changed from the portal.

### Domains step

Video: Verify your domain and connect single sign-on (1 min 44 s). Narrated with an AI-generated voice, with on-screen captions.

[Transcript](/docs/government/video-walkthroughs#verify-your-domain-and-connect-single-sign-on)

The video also covers the Single sign-on step. For later steps, see [Video walkthroughs](/docs/government/video-walkthroughs#admin-series).

Claude for Government uses the domain of a person's email address to decide which tenant they belong to, so at least one verified domain must be registered before anyone else can sign in. If Anthropic already verified the domain you plan to use, you can move straight on to the next step. To add another domain, see [Domains](/docs/government/tenant-admin/identity-and-access#domains), and read the warning there first so that you don't lose the ability to sign in.
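
The domain lookup can be pictured with a minimal sketch. It is an illustration, not the service's code. The names `VERIFIED_DOMAINS` and `tenant_for` and the example domains are placeholders.

```python
from typing import Optional

# Hypothetical mapping of verified domains to tenants (example values only).
VERIFIED_DOMAINS = {"agency.example": "Example Agency"}


def tenant_for(email: str) -> Optional[str]:
    """Return the tenant whose verified domain matches the email, or None."""
    domain = email.rsplit("@", 1)[-1]
    return VERIFIED_DOMAINS.get(domain)


print(tenant_for("pat@agency.example"))  # Example Agency
print(tenant_for("pat@other.example"))   # None
```

In this sketch, an address on an unverified domain maps to no tenant at all.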

### Single sign-on step

Until single sign-on is connected, only tenant administrators and Primary Owners can sign in, and they do so by [emailed link](/docs/government/tenant-admin/identity-and-access#emailed-sign-in-link). The full field reference for both single sign-on protocols is on the [Identity and access](/docs/government/tenant-admin/identity-and-access#single-sign-on) page.

Once single sign-on is connected, people [sign in from a Claude app or the web portal](/docs/government/tenant-admin/identity-and-access#where-sign-in-starts), and Claude for Government sends them to your provider from there. After connecting, use **Test sign-in** on this step to check that it works.
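
As a rough model of who signs in and how, consider the sketch here. The function `sign_in_route` and the role strings are hypothetical. It covers only this step, so it leaves out domains and routing rules, and it does not model the emailed link that Primary Owners and tenant administrators can use if single sign-on fails.

```python
from typing import Optional

# Hypothetical labels for the roles that may use the emailed link before SSO.
EMAILED_LINK_ROLES = {"tenant administrator", "primary owner"}


def sign_in_route(role: str, sso_connected: bool) -> Optional[str]:
    """Return how a person signs in, or None if they can't sign in yet."""
    if sso_connected:
        # Once SSO is connected, sign-ins are redirected to the identity provider.
        return "identity provider"
    if role in EMAILED_LINK_ROLES:
        return "emailed link"
    # Before SSO is connected, every other role is blocked.
    return None


print(sign_in_route("primary owner", sso_connected=False))  # emailed link
print(sign_in_route("user", sso_connected=False))           # None
print(sign_in_route("user", sso_connected=True))            # identity provider
```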

### Provisioning step

This step is optional but highly recommended. If your identity provider supports SCIM (System for Cross-domain Identity Management), you can connect it here so that accounts are created automatically. For instructions, see [SCIM provisioning](/docs/government/tenant-admin/identity-and-access#scim-provisioning). In this step, the SCIM base URL is labeled **Tenant URL**.

You do not have to finish the provider-side setup before moving on. Once your provider has pushed at least one group, you can use the [Identity and access](/docs/government/tenant-admin/identity-and-access#provisioning-rules-scim) page to add provisioning rules that place people by group membership.
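
To show why a group has to arrive before a rule can use it, here is a minimal sketch of placement by group membership. The group follows the general shape of a SCIM 2.0 Group resource. The group name, user IDs, organization name, and the `organization_for` helper are placeholders for illustration. Provisioning rules are an ordered list, and the first match wins.

```python
from typing import Optional

# One group in the SCIM 2.0 Group shape; the name and IDs are hypothetical.
pushed_groups = [
    {
        "schemas": ["urn:ietf:params:scim:schemas:core:2.0:Group"],
        "displayName": "Policy Analysts",
        "members": [{"value": "user-001"}, {"value": "user-002"}],
    },
]

# Hypothetical provisioning rules as (group, organization) pairs,
# with the group chosen from the synced list.
provisioning_rules = [(pushed_groups[0], "Policy Office")]


def organization_for(user_id: str, groups: list, rules: list) -> Optional[str]:
    """Return the organization for a user based on group membership."""
    # Collect all pushed groups that list this user as a member.
    member_of = [
        group
        for group in groups
        if any(m["value"] == user_id for m in group.get("members", []))
    ]
    # The first rule whose group contains the user wins.
    for group, organization in rules:
        if group in member_of:
            return organization
    return None


print(organization_for("user-001", pushed_groups, provisioning_rules))  # Policy Office
print(organization_for("user-001", [], provisioning_rules))             # None
```

With no pushed groups, a group-based rule has nothing to match.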

### Organizations step

You need at least one organization before you can route anyone anywhere. If Anthropic already created one, this step lists it and you can move on. To add one, fill in the **Add organization** form, described under [Adding an organization](/docs/government/tenant-admin/organizations#adding-an-organization).

### Seats and spend caps step

This step lets you give each organization seats and, optionally, a spend cap. It shows a seat-count field for the first seat tier. For per-tier control, use the full [Seats](/docs/government/tenant-admin/seats) page after setup. If the step says there are no seats to distribute, continue to the next step. In that case, each organization needs [a seat tier of its own](#seat-tiers-and-products-steps) before its members can use Claude. You can adjust spend caps later from the tenant [Billing](/docs/government/tenant-admin/credits) page.
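
If you want to plan the split before filling in the fields, a small sketch like this one can check the arithmetic. Seats come from a billing account's pool and are distributed to the organizations that account funds. The `Allocation` type, the `seats_left` helper, the organization names, and all numbers are hypothetical.

```python
from dataclasses import dataclass
from typing import Dict, Optional


@dataclass
class Allocation:
    """Hypothetical plan for one organization in the first seat tier."""
    seats: int
    spend_cap: Optional[float] = None  # The cap is optional.


def seats_left(pool: int, plan: Dict[str, Allocation]) -> int:
    """Return the undistributed seats, or raise if the plan is too large."""
    left = pool - sum(allocation.seats for allocation in plan.values())
    # Flag a plan that asks for more seats than the billing account's pool holds.
    if left < 0:
        raise ValueError(f"plan exceeds the pool by {-left} seats")
    return left


# Example values only.
plan = {
    "Headquarters": Allocation(seats=60, spend_cap=5000.0),
    "Field Office": Allocation(seats=25),
}
print(seats_left(100, plan))  # 15
```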

### Routing step

Routing rules decide which organization a person lands in when they sign in. A new person who does not match any rule cannot sign in at all, so you need at least one rule that covers your users. A single rule that maps your main email domain to your main organization is enough to get started. To add one, use the form:

* In the **If** field, choose **Anyone with email domain**, and in the second field pick the domain.
* In the **Then place in** field, pick the organization.
* Click **Add rule**.

A domain rule that covers your own address also places you in that organization, as a User, at your next sign-in. You keep your tenant administrator access. If no domain rule covers your address, see [how to join an organization yourself](/docs/government/tenant-admin/identity-and-access#accounts-in-no-organization).
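
The effect of a domain rule can be sketched as follows. This is a simplified model rather than the service's logic. The `DomainRule` type, the `route` helper, and the example names are placeholders.

```python
from dataclasses import dataclass
from typing import Optional


@dataclass(frozen=True)
class DomainRule:
    """Hypothetical model of one rule added with the form."""
    domain: str        # If: Anyone with email domain
    organization: str  # Then place in


def route(email: str, rule: DomainRule) -> Optional[str]:
    """Return the organization for an email, or None if the rule doesn't match."""
    domain = email.rsplit("@", 1)[-1]
    if rule.domain == domain:
        return rule.organization
    return None


# One rule that maps the main domain to the main organization (example values).
rule = DomainRule("agency.example", "Headquarters")
print(route("sam@agency.example", rule))      # Headquarters
print(route("sam@contractor.example", rule))  # None
```

For a new person, a result of `None` corresponds to not being able to sign in.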

Rules that match directory groups pushed over SCIM are managed on the full [Identity and access](/docs/government/tenant-admin/identity-and-access#routing-rules) page, which also has a preview tool for testing where a specific email address would land.

### Seat tiers and Products steps

In a tenant with one active organization, the wizard includes the **Seat tiers** and **Products** steps. With more than one, each organization's owner completes these steps in their own [organization setup wizard](/docs/government/org-admin/setup-wizard), whose page describes both steps. The optional **Products** step sets which Claude products your members can sign in to, such as Claude Desktop, Claude Code, and Claude for Microsoft 365.
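
A short sketch shows how the list of steps depends on the number of active organizations. The `wizard_steps` helper is hypothetical, it lists the steps in the order of this page's sections, and it covers tenants with one or more active organizations.

```python
from typing import List


def wizard_steps(active_organizations: int) -> List[str]:
    """Hypothetical helper that lists the tenant wizard's steps."""
    # Listed in the order of the sections on this page.
    steps = [
        "Welcome", "Domains", "Single sign-on", "Provisioning",
        "Organizations", "Seats and spend caps", "Routing",
    ]
    # With one active organization, the wizard includes the two extra steps.
    if active_organizations == 1:
        steps += ["Seat tiers", "Products"]
    steps.append("Finish")
    return steps


print("Seat tiers" in wizard_steps(1))  # True
print("Seat tiers" in wizard_steps(3))  # False
```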

Seat tiers set each person's spend limits. To [see or change your seat tiers](/docs/government/org-admin/seat-tiers) after setup, select **Switch to org view** in the page footer and go to **People > Tiers**.

### Finish step

The last step shows a live readiness checklist. For what the checks mean, see [Readiness](/docs/government/tenant-admin/readiness#tenant-level-checks). **Connect single sign-on** isn't a required step, but members can't sign in until you connect it.

The wizard reads the live state of your tenant, so if something changes later (for example, you remove your only routing rule), the **Resume setup** banner reappears on the tenant admin pages until the checklist is satisfied again.
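
One way to picture this is a banner that is computed from the current state each time instead of being stored as a finished flag. In this minimal sketch, `TenantState` and both helpers are hypothetical, and only two checks are modeled, **Register a domain** and **Add a routing rule**; the Readiness page has the full list.

```python
from dataclasses import dataclass, replace


@dataclass(frozen=True)
class TenantState:
    """Hypothetical snapshot of the tenant's live settings."""
    verified_domains: int
    routing_rules: int
    sso_connected: bool


def show_resume_banner(state: TenantState) -> bool:
    """Show the banner whenever one of the modeled checks fails."""
    # Two of the checks on the Readiness page. SSO is not a required step.
    required = (
        state.verified_domains > 0,
        state.routing_rules > 0,
    )
    return not all(required)


def members_can_sign_in(state: TenantState) -> bool:
    """Members need a verified domain and SSO."""
    return state.sso_connected and state.verified_domains > 0


ready = TenantState(1, 1, sso_connected=True)
print(show_resume_banner(ready))                                 # False
# Removing the only routing rule brings the banner back.
print(show_resume_banner(replace(ready, routing_rules=0)))       # True
# Without SSO, members can't sign in even though these checks pass.
print(members_can_sign_in(replace(ready, sso_connected=False)))  # False
```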