# Tenant restrictions
Source: https://claude.com/docs/government/tenant-admin/tenant-restrictions

Restrict which Claude for Government tenants can be reached from your agency's network by having your network proxy inject an allowlist header.

> **Who this is for:** IT and network administrators who operate their agency's outbound web proxy or secure web gateway and want to prevent users on that network from signing in to Claude for Government with a different agency's account.

Tenant restrictions let you limit which Claude for Government tenants can be reached from your network. Your network appliance adds a header that lists your allowed tenants to each request bound for Claude for Government, and Claude for Government refuses any request that authenticates as a tenant not on that list.

This is useful when people on your network may hold accounts in more than one agency's tenant (for example, a contractor who supports several agencies) and you need to ensure that work done from your network stays within your own tenant.

There is nothing to enable on the Claude for Government side. The presence of the header on a request is what activates the restriction, so it takes effect as soon as your proxy begins injecting the header and applies only to traffic that passes through that proxy.

## How it works

Your agency's network appliance (a forward proxy, secure web gateway, or similar device that can inspect and modify HTTPS traffic) injects an `Anthropic-Allowed-Tenant-Ids` header on every request it forwards to Claude for Government. The header value is a comma-separated list of tenant IDs.

On each request, Claude for Government compares the authenticated user's tenant against the list in the header. When the header is present and the user's tenant is not on the list, the request is refused. When the header is absent, no restriction applies.
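
The comparison can be modeled as a small function. This is a minimal sketch of the behavior described on this page, not the service's implementation. The names `is_request_allowed` and `normalize` are hypothetical, and the sketch assumes the header value is already well formed.

```python
from typing import Optional


def normalize(tenant_id: str) -> str:
    """Hypothetical helper: drop surrounding whitespace and the optional umb_ prefix."""
    return tenant_id.strip().removeprefix("umb_")


def is_request_allowed(user_tenant: str, header_value: Optional[str]) -> bool:
    """Hypothetical model of the check. Assumes header_value is well formed."""
    # No header on the request means no restriction applies.
    if header_value is None:
        return True
    # Header present: the authenticated tenant must appear in the list.
    allowed = {normalize(entry) for entry in header_value.split(",")}
    return normalize(user_tenant) in allowed


mine = "umb_00000000-0000-4000-8000-000000000000"
other = "umb_11111111-1111-4111-8111-111111111111"

print(is_request_allowed(mine, mine))   # True
print(is_request_allowed(other, mine))  # False
print(is_request_allowed(other, None))  # True
```

`user_tenant` comes from authentication, never from the header, which is why the header can remove access but cannot add it.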

The check covers every way a user or integration can reach Claude for Government:

* The web application, including the tenant and organization admin portals
* The desktop application
* Claude Code
* The Claude for Microsoft 365 add-ins
* Direct API calls
* SCIM directory provisioning, the [Compliance API](/docs/government/org-admin/compliance-api), and the [Analytics API](/docs/government/org-admin/analytics-api)

The same check applies at sign-in, so a user signing in to a tenant that is not on the list sees the refusal at the sign-in screen rather than after authentication completes.

> [!NOTE]
>
> A tenant restriction can only narrow access. A user still needs valid credentials for a tenant on the list; the header never grants access to a tenant the user does not already belong to.

## Configure your network proxy

Configure your appliance to do both of the following, in this order, on every request to your Claude for Government domains:

1. **Remove** any `Anthropic-Allowed-Tenant-Ids` header that arrived from the client.
2. **Set** a single `Anthropic-Allowed-Tenant-Ids` header to your allowlist value.
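
Rule syntax differs by vendor, so the two steps above are sketched here in a vendor-neutral way. The sketch assumes request headers are available as a list of name and value pairs; `apply_tenant_restriction`, the host name, and the tenant IDs are hypothetical placeholders.

```python
HEADER = "Anthropic-Allowed-Tenant-Ids"
ALLOWLIST = "umb_00000000-0000-4000-8000-000000000000"  # placeholder tenant ID


def apply_tenant_restriction(
    headers: list[tuple[str, str]], allowlist: str
) -> list[tuple[str, str]]:
    """Hypothetical rewrite rule: remove every client copy, then set one value."""
    # Step 1: remove. Compare case-insensitively so no casing slips through.
    kept = [(name, value) for name, value in headers if name.lower() != HEADER.lower()]
    # Step 2: set exactly one header with the proxy's allowlist.
    return kept + [(HEADER, allowlist)]


incoming = [
    ("Host", "claude-gov.example.com"),  # hypothetical host
    ("anthropic-allowed-tenant-ids", "umb_11111111-1111-4111-8111-111111111111"),
]
outgoing = apply_tenant_restriction(incoming, ALLOWLIST)

for name, value in outgoing:
    print(f"{name}: {value}")
```

A list of pairs is used instead of a dictionary because a client can send the same header name more than once, and every copy has to be removed.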

> [!WARNING]
>
> Your appliance must remove the incoming header before setting its own. If the appliance only appends, ordinary traffic still works, so the misconfiguration is easy to miss. When a client supplies its own value, however, both values reach the server. If the appliance merges them into one list, the client's value is honored and the restriction is bypassed; if it forwards them as two separate headers, that client's requests fail. Most secure web gateway products have a distinct "set" or "overwrite" action that removes and replaces in one step; use that rather than "append" or "add".
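
To see why appending is unsafe, here is a rough model of two ways an appliance might append. Both functions are hypothetical illustrations rather than any vendor's behavior, and the tenant IDs are placeholders.

```python
HEADER = "Anthropic-Allowed-Tenant-Ids"
PROXY_VALUE = "umb_00000000-0000-4000-8000-000000000000"   # placeholder
CLIENT_VALUE = "umb_11111111-1111-4111-8111-111111111111"  # placeholder

Headers = list[tuple[str, str]]


def append_as_second_header(headers: Headers, value: str) -> Headers:
    """Hypothetical append: keep the client's header and add another one."""
    return headers + [(HEADER, value)]


def append_by_merging(headers: Headers, value: str) -> Headers:
    """Hypothetical append: join all values into one comma-separated header."""
    existing = [v for n, v in headers if n.lower() == HEADER.lower()]
    others = [(n, v) for n, v in headers if n.lower() != HEADER.lower()]
    return others + [(HEADER, ", ".join(existing + [value]))]


def values_at_server(headers: Headers) -> list[str]:
    """Return one entry per allowlist header that the server would receive."""
    return [v for n, v in headers if n.lower() == HEADER.lower()]


for action in (append_as_second_header, append_by_merging):
    # An ordinary client sends no header, so the result looks correct.
    print(action.__name__, values_at_server(action([], PROXY_VALUE)))
    # A client that sends its own header exposes the misconfiguration.
    print(action.__name__, values_at_server(action([(HEADER, CLIENT_VALUE)], PROXY_VALUE)))
```

With a client-supplied value, the first function forwards two headers, which the service rejects. The second forwards a single valid list that now includes the client's tenant.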

Apply the rule to requests for the Claude for Government domains provided to you during onboarding, and to your agency's own custom domain if you have one. Because Claude for Government is served over HTTPS, your appliance must perform TLS inspection for these hosts so that it can decrypt each request, add the header, and re-encrypt the request before forwarding it.
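
A minimal sketch of scoping the rule by host follows. The two domains and `needs_tenant_header` are hypothetical; substitute the domains from your onboarding. The sketch assumes exact host names, so adjust it if you were given a wildcard.

```python
from urllib.parse import urlsplit

# Hypothetical placeholders: use your onboarding domains and custom domain.
RESTRICTED_HOSTS = {"claude-gov.example.com", "ai.agency.example"}


def needs_tenant_header(url: str) -> bool:
    """Hypothetical host filter. Assumes exact matches, not wildcards."""
    # hostname is lowercased and has any port removed.
    host = urlsplit(url).hostname or ""
    # Treat a fully qualified name with a trailing dot as the same host.
    return host.rstrip(".") in RESTRICTED_HOSTS


print(needs_tenant_header("https://AI.agency.example:443/chat"))            # True
print(needs_tenant_header("https://claude-gov.example.com.other.example"))  # False
```

Matching the full host name rather than a substring keeps your tenant IDs from being sent to unrelated sites with similar names.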

Requests that do not pass through your appliance (for example, from a device that is off your network) do not carry the header and are not restricted. Pair this feature with the controls you already use to route managed devices through the appliance.

## Header format

The header name is `Anthropic-Allowed-Tenant-Ids`. Header names are not case-sensitive, so your appliance may send the name in any casing.

The value is one or more tenant IDs separated by commas. A tenant ID has the form `umb_` followed by a lowercase UUID with dashes. The `umb_` prefix is optional, and whitespace around each ID is ignored. The UUID must be lowercase; an uppercase or mixed-case value is rejected as invalid.

```text
Anthropic-Allowed-Tenant-Ids: umb_00000000-0000-4000-8000-000000000000
```

For more than one tenant, separate the IDs with commas:

```text
Anthropic-Allowed-Tenant-Ids: umb_00000000-0000-4000-8000-000000000000, umb_11111111-1111-4111-8111-111111111111
```
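
If you generate your proxy configuration from a script, it can help to normalize IDs first, since a UUID copied in uppercase would be rejected. The following is a small sketch; `build_header_value` is a hypothetical helper and the IDs are placeholders.

```python
import uuid


def build_header_value(tenant_ids: list[str]) -> str:
    """Hypothetical helper: format tenant IDs for the allowlist header."""
    formatted = []
    for raw in tenant_ids:
        bare = raw.strip().lower().removeprefix("umb_")
        # uuid.UUID raises ValueError on malformed input, and str() returns
        # the lowercase form with dashes.
        formatted.append(f"umb_{uuid.UUID(bare)}")
    return ", ".join(formatted)


value = build_header_value([
    "00000000-0000-4000-8000-000000000000",        # placeholder, no prefix
    " umb_ABCDEF00-1111-4111-8111-111111111111 ",  # placeholder, uppercase
])
print(f"Anthropic-Allowed-Tenant-Ids: {value}")
```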

### Finding your tenant ID

Anthropic provides your tenant ID during onboarding. If you do not have it on hand, contact Anthropic support and ask for the tenant ID for your deployment.

## What a blocked user sees

A user who tries to sign in to a tenant that is not on your allowlist sees a refusal page titled **This account isn't permitted from this network**, with guidance to sign in with an authorized account or contact their IT administrator.

A user who is already signed in when the restriction takes effect, or whose application makes a request in the background, receives an error in the product reading **Your organization restricts which accounts can be used from this network. Contact your IT administrator.** Direct API calls return HTTP 403 with the error code `tenant_restriction_violation` and the message `Access restricted by network policy. Contact your IT administrator.`
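
An API client may want to tell this refusal apart from other 403 responses. Below is a minimal sketch with a hypothetical `is_tenant_block` helper. This page does not specify the layout of the response body, so the sketch searches the raw text for the error code, and the sample bodies are assumptions.

```python
ERROR_CODE = "tenant_restriction_violation"


def is_tenant_block(status: int, body: str) -> bool:
    """Hypothetical check for a tenant restriction refusal."""
    # Assumption: the error code appears somewhere in the response body.
    return status == 403 and ERROR_CODE in body


# Hypothetical response bodies, for illustration only.
blocked_body = '{"error": {"code": "tenant_restriction_violation"}}'
other_body = '{"error": {"code": "some_other_error"}}'

print(is_tenant_block(403, blocked_body))  # True
print(is_tenant_block(403, other_body))    # False
```

Retrying the same request through the same proxy will keep failing until the allowlist or the account changes, so surface the error to the user instead of retrying.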

The refusal does not tell the user which tenants are permitted. Keep a record of your allowlist alongside your proxy configuration so that your help desk can answer user questions without inspecting the appliance.

## How invalid headers are handled

Claude for Government rejects malformed headers so that a misconfigured proxy fails visibly rather than silently allowing everything through. A request is rejected with HTTP 400 and the error code `tenant_restriction_header_invalid` when any of the following is true:

* The header is present but empty, or contains only whitespace or commas.
* Any value in the list is not a valid tenant ID.
* The list contains more than 64 tenant IDs.
* The request carries more than one `Anthropic-Allowed-Tenant-Ids` header.

A request with no `Anthropic-Allowed-Tenant-Ids` header at all is not restricted.
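
The rules above can be turned into a preflight check to run before deploying a new allowlist. This is a sketch based only on the listed conditions, not the service's validator, and `find_header_problem` is a hypothetical name.

```python
import re
from typing import Optional

# Optional umb_ prefix followed by a lowercase UUID with dashes.
TENANT_ID = re.compile(r"(?:umb_)?[0-9a-f]{8}(?:-[0-9a-f]{4}){3}-[0-9a-f]{12}")
MAX_TENANT_IDS = 64


def find_header_problem(values: list[str]) -> Optional[str]:
    """Hypothetical linter. `values` holds one item per header on the request."""
    if not values:
        return None  # No header at all: valid, but unrestricted.
    if len(values) > 1:
        return "more than one header"
    entries = [entry.strip() for entry in values[0].split(",")]
    if not any(entries):
        return "header is empty"  # Empty, or only whitespace and commas.
    if len(entries) > MAX_TENANT_IDS:
        return "too many tenant IDs"
    for entry in entries:
        if not TENANT_ID.fullmatch(entry):
            return f"invalid tenant ID: {entry!r}"
    return None


good = "umb_00000000-0000-4000-8000-000000000000"
print(find_header_problem([good]))        # None
print(find_header_problem([" , "]))       # header is empty
print(find_header_problem([good, good]))  # more than one header
```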

## Verifying the configuration

You can confirm the restriction is working before rolling it out broadly.

To confirm a block, temporarily set the proxy's allowlist to a tenant ID you do not own (any validly formatted ID works), then sign in to your own tenant from a browser that routes through the proxy. You should see the **This account isn't permitted from this network** refusal page. A direct API request in the same configuration should return HTTP 403 with the error code `tenant_restriction_violation`.
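
One way to get a validly formatted ID that you do not own is to generate a random one. This short sketch uses the Python standard library; `make_test_tenant_id` is a hypothetical helper.

```python
import uuid


def make_test_tenant_id() -> str:
    """Hypothetical helper: return a well-formed ID built from a random UUID."""
    # A UUID formats as lowercase with dashes, as the header requires.
    return f"umb_{uuid.uuid4()}"


print(make_test_tenant_id())
```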

To confirm normal access, set the proxy's allowlist to your real tenant ID, then repeat the sign-in and the API request. Both should succeed.

To confirm the appliance is overwriting rather than appending, have the test client send its own `Anthropic-Allowed-Tenant-Ids` header with your real tenant ID while the proxy's allowlist is set to an ID you do not own. The request should still return 403 (the proxy's value wins), not 400 (two headers reached the server) or 200 (the client's value reached the server).
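
The overwrite test can be scripted along these lines. This is a sketch that assumes an explicit forward proxy and that the error code appears in the response body. The function names are hypothetical, and you supply the API URL, proxy URL, CA bundle, and authentication headers for your own environment.

```python
import ssl
import urllib.error
import urllib.request
from typing import Optional

HEADER = "Anthropic-Allowed-Tenant-Ids"


def probe(url: str, proxy_url: str, auth_headers: dict[str, str],
          real_tenant_id: str, ca_file: Optional[str] = None) -> tuple[int, str]:
    """Hypothetical probe: send a client-supplied header through the proxy."""
    # With TLS inspection, the client must trust the appliance's CA.
    context = ssl.create_default_context(cafile=ca_file)
    opener = urllib.request.build_opener(
        urllib.request.ProxyHandler({"https": proxy_url}),
        urllib.request.HTTPSHandler(context=context),
    )
    headers = {**auth_headers, HEADER: real_tenant_id}
    request = urllib.request.Request(url, headers=headers)
    try:
        with opener.open(request, timeout=30) as response:
            return response.status, response.read().decode("utf-8", "replace")
    except urllib.error.HTTPError as error:
        # urllib raises on 4xx responses, which this test expects.
        return error.code, error.read().decode("utf-8", "replace")


def interpret(status: int, body: str) -> str:
    """Map the result to a verdict. Assumes the error code is in the body."""
    if status == 403 and "tenant_restriction_violation" in body:
        return "pass: the proxy's value wins"
    if status == 400 and "tenant_restriction_header_invalid" in body:
        return "fail: two headers reached the server"
    if status == 200:
        return "fail: the client's value reached the server"
    return f"inconclusive: HTTP {status}"
```

Run it as `print(interpret(*probe(url, proxy_url, auth_headers, real_tenant_id, ca_file)))`. Checking the error code as well as the status matters because the appliance itself could also return a 403. A 400 can also mean the proxy's own allowlist value is malformed, so rule that out first.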

## Things to know

* Personal Claude accounts use `claude.ai`, which is a separate host from the Claude for Government service. A personal account cannot sign in to Claude for Government, and a Claude for Government account cannot sign in to `claude.ai`. The header-based restriction on this page applies only to Claude for Government traffic; it does not govern access to `claude.ai`.