# Tenant usage keys
Source: https://claude.com/docs/government/tenant-admin/usage-keys

Create a key that reads usage and estimated cost across organizations in your tenant through the Analytics API, as one total or by organization.

> **Who this is for:** Tenant administrators, and the teams who need usage and estimated cost for several organizations in their own tools. For a single organization's figures, see the [Analytics API](/docs/government/org-admin/analytics-api) page instead.

A tenant usage key lets a script read usage and estimated cost across organizations in your tenant through the [Analytics API](/docs/government/org-admin/analytics-api), as one total or by organization. It doesn't return members' names, email addresses, or IDs, and it doesn't return conversation content, files, or anything your users type into Claude. Tenant usage keys are in beta.

## Create a tenant usage key

1. In the [tenant admin portal](/docs/government/tenant-admin/overview), go to **Settings > Config**, expand **Tenant usage keys** under **Admin Console**, turn on its switch, and click **Save changes**. If you don't see the setting, contact your Anthropic representative.
2. Go to **Settings > Admin API keys**, and under **This key can read**, select **Usage and cost reports**.
3. Enter a name and click **Create key**.
4. Copy the key and store it somewhere safe before you click **Done**. The full key is shown only once.

[Rotate or revoke](/docs/government/org-admin/admin-api-keys#rotate-or-revoke-a-key) a key to replace it or stop it from working. If you turn off the **Tenant usage keys** setting for the tenant, requests that use these keys are refused, but the keys aren't revoked.

## Organizations that a tenant usage key reads

While **Tenant usage keys** is on for the tenant, a tenant usage key can read every organization in the tenant that isn't excluded, whether the organization is active or deactivated. It can also read usage from before the setting was turned on.

Unless you [lock](/docs/government/config/overview#locks) **Tenant usage keys** on for the tenant, an organization is excluded when either of these is true on its own **Config** page:

* **Tenant usage keys** is saved as off.
* **Analytics API** is saved as off, the tenant hasn't locked it on, and **Tenant usage keys** isn't saved as on.

An **Analytics API** setting that's off only by default, or only because the value comes from the tenant, doesn't exclude an organization.
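
These exclusion rules can be written as a small function. This is a sketch for reasoning about your settings, not how the service evaluates them. The function and argument names are hypothetical, and `None` stands for a setting that the organization hasn't saved on its own **Config** page. The return values reuse the `excluded_because` values from the response.

```python
from typing import List, Optional


def exclusion_reasons(
    usage_keys_locked_on: bool,  # Tenant locked Tenant usage keys on
    analytics_locked_on: bool,  # Tenant locked Analytics API on
    org_usage_keys: Optional[bool],  # Organization's saved value, None if unsaved
    org_analytics: Optional[bool],  # Organization's saved value, None if unsaved
) -> List[str]:
    """Hypothetical helper: list the rules that exclude an organization."""
    # Locking Tenant usage keys on overrides both rules.
    if usage_keys_locked_on:
        return []
    reasons = []
    # Rule 1: Tenant usage keys is saved as off.
    if org_usage_keys is False:
        reasons.append("tenant_usage_keys_off")
    # Rule 2: Analytics API is saved as off, isn't locked on by the tenant,
    # and Tenant usage keys isn't saved as on.
    if org_analytics is False and not analytics_locked_on and org_usage_keys is not True:
        reasons.append("analytics_api_off")
    return reasons


print(exclusion_reasons(False, False, None, False))  # ['analytics_api_off']
print(exclusion_reasons(False, False, True, False))  # []
```

The checks use `is False` so that an unsaved setting (`None`) never counts as saved off.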

A request that covers an excluded organization returns a 400 error. To avoid the error:

* **Read the other organizations**: add `allow_excluded_organizations=true`, or list the organizations to read in `organization_ids[]`. With `organization_ids[]`, an organization that you don't name, such as one created later, is left out of the response without an error.
* **Read every organization**: on the [tenant Config page](/docs/government/tenant-admin/configuration), choose [**Must use this value**](/docs/government/config/overview#locks) for **Tenant usage keys** and save.
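
The two ways to read the other organizations differ only in the query string. This minimal sketch builds either one. The function name and the sample IDs are hypothetical, and it assumes that you send several IDs by repeating `organization_ids[]`.

```python
from typing import List, Optional
from urllib.parse import urlencode


def organization_scope(organization_ids: Optional[List[str]] = None) -> str:
    """Hypothetical helper: build the query fragment that selects organizations."""
    if not organization_ids:
        # No list: skip excluded organizations and read the rest.
        return urlencode([("allow_excluded_organizations", "true")])
    if len(organization_ids) > 100:
        raise ValueError("organization_ids[] accepts up to 100 IDs")
    # Assumption: one organization_ids[] pair per ID.
    pairs = [("organization_ids[]", org_id) for org_id in organization_ids]
    return urlencode(pairs, safe="[]")


print(organization_scope())  # allow_excluded_organizations=true
# org_a and org_b are placeholder IDs.
print(organization_scope(["org_a", "org_b"]))
```

A fixed list suits a report on known organizations. For a tenant-wide total, `allow_excluded_organizations=true` avoids silently missing an organization that your list doesn't name.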

## Send a request with a tenant usage key

Send requests to the same paths and with the same headers as in [Send a request to the Analytics API](/docs/government/org-admin/analytics-api#send-a-request-to-the-analytics-api). The Analytics API's parameters work the same way, except for these:

* **Days**: set `starting_at`, and `ending_at` if you send it, to midnight UTC. Leave out `time_bucket_width` or set it to `1d`. If the range includes today (in UTC), today is left out of the results. Yesterday becomes readable at 01:00 UTC today; until then, a range that covers it returns a 400 error.
* **Members**: `group_by[]=actor`, `actor_ids[]`, and `exclude_deleted_users` return a 400 error.

For figures by member or by hour, use an [organization's key](/docs/government/org-admin/analytics-api#get-access-to-the-analytics-api).
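
A scheduled script can apply the **Days** rules by choosing a range that ends at the last readable midnight. This is a minimal sketch with a hypothetical function name. It assumes that `ending_at` is exclusive, so a range ending at midnight covers days up to but not including that date.

```python
from datetime import datetime, timedelta, timezone
from typing import Tuple


def last_readable_days(now: datetime, days: int) -> Tuple[str, str]:
    """Hypothetical helper: return (starting_at, ending_at) for the latest readable days."""
    now = now.astimezone(timezone.utc)
    today = now.replace(hour=0, minute=0, second=0, microsecond=0)
    # Assumption: ending_at is exclusive, so ending at today's midnight covers yesterday.
    # Yesterday is readable from 01:00 UTC; before that, stop one day earlier.
    end = today if now.hour >= 1 else today - timedelta(days=1)
    start = end - timedelta(days=days)
    fmt = "%Y-%m-%dT%H:%M:%SZ"
    return start.strftime(fmt), end.strftime(fmt)


early = datetime(2026, 11, 7, 0, 30, tzinfo=timezone.utc)
print(last_readable_days(early, 7))  # ('2026-10-30T00:00:00Z', '2026-11-06T00:00:00Z')
```

In a real run, pass `datetime.now(timezone.utc)` as `now`.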

These parameters work only with a tenant usage key:

| Parameter | Description |
| - | - |
| `group_by[]=organization_id` | Splits the rows by organization. |
| `organization_ids[]` | Reads only these organizations, given by the `id` values in the response's `organizations`. Up to 100. |
| `allow_excluded_organizations` | Set to `true` to read the other organizations when the request covers an [excluded](#organizations-that-a-tenant-usage-key-reads) one. |

This request returns the estimated cost for each organization in October 2026:

```http theme={null}
GET https://<claude-for-government-host>/gateway-api/v1/organizations/analytics/cost?starting_at=2026-10-01T00:00:00Z&ending_at=2026-11-01T00:00:00Z&group_by[]=organization_id
x-api-key: <your-tenant-usage-key>
anthropic-beta: analytics-usage-cost-2026-08-24
```

For your full address and a sample curl command, go to **Settings > Admin API keys** in the tenant admin portal.
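
The same request can be built with the Python standard library. This is a minimal sketch: the path, parameters, and headers come from the example request, and the function names and the `host` and `api_key` arguments are placeholders that you replace with your own values.

```python
import json
from urllib.parse import urlencode
from urllib.request import Request, urlopen


def build_cost_request(host: str, api_key: str, starting_at: str, ending_at: str) -> Request:
    """Hypothetical helper: build a cost request grouped by organization."""
    query = urlencode(
        [
            ("starting_at", starting_at),
            ("ending_at", ending_at),
            ("group_by[]", "organization_id"),
        ],
        safe="[]:",  # Keep brackets and colons unescaped, as in the example URL.
    )
    url = f"https://{host}/gateway-api/v1/organizations/analytics/cost?{query}"
    headers = {
        "x-api-key": api_key,
        "anthropic-beta": "analytics-usage-cost-2026-08-24",
    }
    return Request(url, headers=headers)


def send(request: Request) -> dict:
    """Hypothetical helper: send the request and parse the JSON body."""
    # A response can take close to a minute, so the timeout is at least 60 seconds.
    # urlopen raises HTTPError on 4xx and 5xx.
    with urlopen(request, timeout=60) as response:
        return json.load(response)
```

Call `send(build_cost_request(host, api_key, "2026-10-01T00:00:00Z", "2026-11-01T00:00:00Z"))`, and read the key from a secret store or environment variable instead of writing it into the script.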

## Response fields for tenant usage keys

The [example request](#send-a-request-with-a-tenant-usage-key) returns a response like this one, shortened to one row, one organization, and three of the `group` fields:

```json theme={null}
{
  "data": [
    {
      "starting_at": "2026-10-01T00:00:00Z",
      "ending_at": "2026-11-01T00:00:00Z",
      "group": {
        "product": null,
        "model": null,
        "organization_id": "org_00000000-0000-0000-0000-000000000000"
      },
      "cost": {
        "currency": "USD",
        "amount": "43157.180000",
        "list_amount": "43157.180000",
        "requests": 4698
      }
    }
  ],
  "has_more": false,
  "next_page": null,
  "data_refreshed_at": "2026-11-07T00:00:00Z",
  "organizations": [
    {
      "id": "org_00000000-0000-0000-0000-000000000000",
      "name": "Field Services",
      "deactivated": false,
      "billing_account_id": "proc_00000000-0000-0000-0000-000000000000",
      "billing_account_name": "Operations",
      "included": true,
      "excluded_because": null
    }
  ]
}
```

`amount` is in US cents, and [leaves out usage on Anthropic-managed tiers](/docs/government/org-admin/analytics-api#what-the-estimated-cost-covers).
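
Because `amount` is a decimal string in cents, the example row's `43157.180000` is about $431.57. This sketch converts amounts to dollars. The function name is hypothetical, and rounding half up to whole cents is an assumption that you can change to match your reporting rules.

```python
from decimal import ROUND_HALF_UP, Decimal
from typing import Iterable


def total_dollars(amounts_in_cents: Iterable[str]) -> Decimal:
    """Hypothetical helper: sum `amount` strings (US cents) and return US dollars."""
    # Decimal keeps the fractional cents exact while summing.
    cents = sum((Decimal(amount) for amount in amounts_in_cents), Decimal(0))
    # Assumption: round half up, once, after summing.
    return (cents / 100).quantize(Decimal("0.01"), rounding=ROUND_HALF_UP)


print(total_dollars(["43157.180000"]))  # 431.57
```

Rounding once at the end keeps fractional cents in individual rows from being lost.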

In addition to the [Analytics API's response fields](/docs/government/org-admin/analytics-api#read-the-response), a response to a request with a tenant usage key includes these fields:

| Field | Description |
| - | - |
| `group.organization_id` | The organization, or `null` if you don't group by it. |
| `organizations` | Each organization that the request covers, including ones with no usage and excluded ones, with its `id`, `name`, and `deactivated` status. |
| `billing_account_id`, `billing_account_name` | In `organizations`, the [billing account](/docs/government/overview#billing-accounts) that the organization uses today. Earlier usage may have been billed to another account. |
| `included`, `excluded_because` | In `organizations`, `included` is `false` for an [excluded](#organizations-that-a-tenant-usage-key-reads) organization, and `excluded_because` names the setting that excluded it: `tenant_usage_keys_off` or `analytics_api_off`. An excluded organization's usage isn't in `data`, so a missing row doesn't mean zero for it. |
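
To keep excluded organizations from looking like zero usage, start from `organizations` and then add the rows in `data`. This is a minimal sketch with a hypothetical function name and made-up sample values. It assumes that the request used `group_by[]=organization_id` and that `data` holds the rows from every page.

```python
from decimal import Decimal
from typing import Dict, Optional


def cents_by_organization(response: dict) -> Dict[str, Optional[Decimal]]:
    """Hypothetical helper: map organization ID to cents, or None when excluded."""
    # Included organizations start at zero, and excluded ones start as None.
    totals = {
        org["id"]: Decimal(0) if org["included"] else None
        for org in response["organizations"]
    }
    # Excluded organizations have no rows in `data`, so they stay None.
    for row in response["data"]:
        totals[row["group"]["organization_id"]] += Decimal(row["cost"]["amount"])
    return totals


# Made-up sample, trimmed to the fields that the function reads.
sample = {
    "data": [{"group": {"organization_id": "org_a"}, "cost": {"amount": "125.500000"}}],
    "organizations": [
        {"id": "org_a", "included": True},
        {"id": "org_b", "included": True},
        {"id": "org_c", "included": False},
    ],
}
print(cents_by_organization(sample))
```

In the sample, `org_b` totals zero, and `org_c` maps to `None` so that a report can show it as unknown.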

`data_refreshed_at` is a timestamp at midnight UTC, or `null` when no day in the range can be read yet. The response includes every day in your range once `data_refreshed_at` is at or after the `ending_at` that you sent. A day's figures can still rise after that, so keep a copy of the figures that you report.
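
A script can make this comparison before it publishes a report. This sketch uses hypothetical function names and assumes timestamps in the format of the example response.

```python
from datetime import datetime
from typing import Optional


def parse_utc(value: str) -> datetime:
    """Hypothetical helper: parse a timestamp such as 2026-11-07T00:00:00Z."""
    # fromisoformat accepts a trailing "Z" only from Python 3.11, so convert it.
    return datetime.fromisoformat(value.replace("Z", "+00:00"))


def range_is_complete(data_refreshed_at: Optional[str], ending_at: str) -> bool:
    """Hypothetical helper: True when every day in the range is included."""
    if data_refreshed_at is None:  # JSON null: no day in the range is readable yet
        return False
    return parse_utc(data_refreshed_at) >= parse_utc(ending_at)


print(range_is_complete("2026-11-07T00:00:00Z", "2026-11-01T00:00:00Z"))  # True
```

A `True` result means that no day is missing, not that the figures are final.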

## Rate limits for tenant usage keys

Send at most six requests per minute across your tenant usage keys, and at most two at the same time. Each page of results takes one request. A request over the rate limit returns a [429 error](/docs/government/org-admin/analytics-api#troubleshoot-errors).
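
One way to stay under both limits is to read pages one at a time and pause between them. This is a minimal sketch, assuming that no other script uses your tenant usage keys at the same time. `fetch_page` is a hypothetical function that you supply: it takes the previous response's `next_page` value (`None` for the first page), sends one request, and returns the parsed response. The 11-second pause is also an assumption.

```python
import time
from typing import Callable, List, Optional

# Six requests per minute is one every 10 seconds; the extra second is an assumed margin.
PAUSE_SECONDS = 11.0


def read_all_rows(
    fetch_page: Callable[[Optional[str]], dict],  # Hypothetical, supplied by you
    sleep: Callable[[float], None] = time.sleep,
) -> List[dict]:
    """Hypothetical helper: collect `data` rows from every page, one request at a time."""
    rows: List[dict] = []
    next_page: Optional[str] = None
    while True:
        page = fetch_page(next_page)
        rows.extend(page["data"])
        if not page["has_more"]:
            return rows
        next_page = page["next_page"]
        # Each page is one request, so pause before asking for the next one.
        sleep(PAUSE_SECONDS)
```

The limit applies across all your tenant usage keys, so scripts that run at the same time need to share this budget.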

## Troubleshoot tenant usage key errors

Requests with a tenant usage key can return these errors. For other errors, see [Troubleshoot errors](/docs/government/org-admin/analytics-api#troubleshoot-errors) on the Analytics API page.

| Status | Message or code | What to do |
| - | - | - |
| 400 | `tenant_usage_keys_disabled` | Turn on the **Tenant usage keys** setting, as in step 1 of [Create a tenant usage key](#create-a-tenant-usage-key). |
| 400 | `organization_excluded` or `all_organizations_excluded` | See [Organizations that a tenant usage key reads](#organizations-that-a-tenant-usage-key-reads). |
| 400 | `organization_ids[] may only contain this tenant's organizations` | Use the `id` values in the response's `organizations`. |
| 400 | `too_many_organizations` | The request covers more than 500 organizations. Name up to 100 in `organization_ids[]`. The **Organizations** page in the tenant admin portal shows each active organization's ID. |
| 400 | `whole_days_only` | Set `starting_at` and `ending_at` to midnight UTC, and leave out `time_bucket_width` or set it to `1d`. |
| 400 | `day_not_settled` | Send the request again after 01:00 UTC, or end the range before the day that the message names. |
| 400 | `<parameter> is not available to a tenant's key` | Leave out the parameter, or use an organization's key. |
| 401 | `invalid or revoked admin API key` | Check the key, or [create a new one](#create-a-tenant-usage-key). |
| 403 | `tenant_usage_keys_unavailable` | Anthropic has turned these keys off for your tenant. Contact your Anthropic representative. |
| 403 | `missing_scope` for `read:analytics` | [Create a key](#create-a-tenant-usage-key) with **Usage and cost reports** selected. |
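
An unattended script needs to know which of these errors are worth retrying. This sketch sorts them into groups. The function name and the group names are hypothetical, and it assumes that you've already read the status and the message or code from the error response.

```python
# The 400 error that needs the Tenant usage keys setting turned on.
NEEDS_ADMIN = {"tenant_usage_keys_disabled"}


def classify_error(status: int, code: str) -> str:
    """Hypothetical helper: suggest how a script should react to an error."""
    # The same request can succeed later: after a pause, or after 01:00 UTC.
    if status == 429 or code == "day_not_settled":
        return "retry_later"
    # Key, scope, and setting problems need a person to act.
    if status in (401, 403) or code in NEEDS_ADMIN:
        return "needs_admin"
    # For the remaining 400 errors in the table, check the request's parameters.
    if status == 400:
        return "change_request"
    return "unknown"


print(classify_error(400, "day_not_settled"))  # retry_later
print(classify_error(400, "whole_days_only"))  # change_request
```

Resend a request unchanged only for `retry_later`; for the other groups, log the error and stop.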